# Step 4: Clinical Protocol Operations and Statistics

## Purpose

This subskill generates the operational, assessment, and statistical sections (8-11) of a clinical study protocol. It adds efficacy and safety assessments, adverse event reporting, statistical analysis plan with sample size calculation, regulatory/operational considerations, and references to complete the protocol.

## Prerequisites

**Required Files:**
- `waypoints/intervention_metadata.json` (must contain `protocol_template` field from Step 2)
- `waypoints/01_clinical_research_summary.json`
- `waypoints/02_protocol_foundation.md` (sections 1-5 from Step 2)
- `waypoints/03_protocol_intervention.md` (sections 6-7 from Step 3)
- `waypoints/02_protocol_metadata.json` (must show step_3_status: "completed")
- `scripts/sample_size_calculator.py` (for sample size calculation)

## What This Subskill Does

1. Verifies Step 3 completion
2. **Performs sample size calculation** (asks user for parameters, runs calculator script)
3. Reads protocol template (from metadata) and shared guidance
4. Synthesizes operational and statistical content for Sections 8-11
5. Creates new file `waypoints/04_protocol_operations.md` with Sections 8-11
6. **Concatenates all protocol sections** into `waypoints/02_protocol_draft.md`
7. Updates protocol and intervention metadata

## Execution Flow

### Step 1: Verify Step 3 Completion

Read `waypoints/02_protocol_metadata.json` and verify:
- `step_3_status` is "completed"
- `waypoints/02_protocol_foundation.md` exists (Sections 1-5)
- `waypoints/03_protocol_intervention.md` exists (Sections 6-7)
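
A minimal sketch of these three checks, assuming `step_3_status` is a top-level key in the metadata file. The helper name `step_3_problems` is hypothetical.

```python
import json
from pathlib import Path


def step_3_problems(waypoints="waypoints"):
    """Hypothetical helper: list unmet prerequisites (empty list = ready)."""
    root = Path(waypoints)
    problems = []

    metadata_path = root / "02_protocol_metadata.json"
    if metadata_path.is_file():
        metadata = json.loads(metadata_path.read_text(encoding="utf-8"))
        # Assumption: step_3_status is a top-level key.
        status = metadata.get("step_3_status")
        if status != "completed":
            problems.append(f"step_3_status is {status!r}")
    else:
        problems.append(f"missing {metadata_path.name}")

    # Sections 1-5 and Sections 6-7 must both exist on disk.
    for name in ("02_protocol_foundation.md", "03_protocol_intervention.md"):
        if not (root / name).is_file():
            problems.append(f"missing {name}")
    return problems
```

Collecting every problem, rather than stopping at the first, lets the user fix them all in one pass.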

**If Step 3 not completed:**
```
Error: Step 3 must be completed before Phase 4.
Phase 3 status: [current status]

Please complete Step 3 first to generate intervention details (Sections 6-7).
```
Exit.

**If Step 3 completed:** Proceed to Step 2 (Calculate Sample Size).

### Step 2: Calculate Sample Size

**BEFORE generating Section 9, perform sample size calculation.**

#### 2.1 Extract Endpoint Information

Read from `waypoints/02_protocol_draft.md` Section 3 (Objectives and Endpoints):
- Primary endpoint description
- Classify endpoint type:
  - Continuous: Mean change, score change (e.g., "Mean change from baseline in systolic blood pressure")
  - Binary: Proportion, success rate, response rate (e.g., "Proportion of participants achieving treatment success")
  - Time-to-event: Survival, time to progression (Note: Not commonly used for primary endpoint in Phase 2/3, but possible)

#### 2.2 Determine Study Design

From Section 4 (Study Design):
- RCT (randomized controlled trial) vs Single-arm
- Superiority vs Non-inferiority

#### 2.3 Prompt User for Statistical Parameters

**For CONTINUOUS endpoints:**

Ask user conversationally:
```
📊 Sample Size Calculation - Continuous Endpoint

Primary Endpoint: [From Section 3, e.g., "Mean reduction in systolic blood pressure at 6 months"]

To calculate sample size, I need the following information from you:

1. Expected effect size (mean difference between groups):
   Based on similar trials from Phase 1: [e.g., "5 mmHg reduction expected"]

   Please confirm or provide your expected effect size (as a number): ___

2. Expected standard deviation:
   Based on similar trials from Phase 1: [e.g., "Standard deviation typically 15 mmHg"]

   Please confirm or provide expected standard deviation: ___

3. Study design (default: superiority):
   - Superiority (showing intervention is better than control)
   - Non-inferiority (showing intervention is not worse than control)

   Your choice (superiority/noninferiority, default: superiority): ___

Optional parameters (press Enter to use defaults):
- Alpha (Type I error rate): 0.05 (5%)
- Power: 0.80 (80%)
- Expected dropout rate: 0.15 (15%)

Would you like to customize these optional parameters? (Yes/No, default: No)
```

If user wants to customize optional parameters, ask for each.

**For BINARY endpoints:**

Ask user conversationally:
```
📊 Sample Size Calculation - Binary Endpoint

Primary Endpoint: [From Section 3, e.g., "Treatment success rate at 6 months"]

To calculate sample size, I need the following information from you:

1. Expected proportion in CONTROL group:
   Based on similar trials from Phase 1: [e.g., "60% success rate in control"]

   Please provide control group proportion (0 to 1, e.g., 0.60 for 60%): ___

2. Expected proportion in TREATMENT group:
   Based on similar trials from Phase 1: [e.g., "75% success rate in treatment"]

   Please provide treatment group proportion (0 to 1, e.g., 0.75 for 75%): ___

3. Study design (default: superiority):
   - Superiority (showing intervention is better than control)
   - Non-inferiority (showing intervention is not worse than control)

   Your choice (superiority/noninferiority, default: superiority): ___

Optional parameters (press Enter to use defaults):
- Alpha (Type I error rate): 0.05 (5%)
- Power: 0.80 (80%)
- Expected dropout rate: 0.15 (15%)

Would you like to customize these optional parameters? (Yes/No, default: No)
```

**For TIME-TO-EVENT endpoints (if applicable):**

Note: The sample size calculator may not support time-to-event endpoints. If the primary endpoint is time-to-event, use the pattern-based approach (enrollment numbers from similar trials in Step 1 research) and add a disclaimer.

#### 2.4 Run Sample Size Calculator Script

**For non-inferiority designs, do not run the calculator,** whether the design comes from Section 4 (step 2.2) or from the user's answer at 2.3. The calculator has no option for a non-inferiority margin, so it cannot size these trials. Instead, follow the "If script fails" steps in 2.5, and show the "If sample size calculation fails" warning under Error Handling with `[error message]` replaced by "The calculator cannot size non-inferiority trials because it takes no non-inferiority margin." If Section 4 and the user's answer at 2.3 name different designs (keeping the superiority default counts as an answer), also tell the user that they differ, so they can correct whichever one is wrong.
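
This rule reduces to two independent decisions, sketched here under the assumption that each design is recorded as a short string such as `superiority` or `non-inferiority`. The helper name `plan_calculation` is hypothetical.

```python
def plan_calculation(section_4_design, user_design="superiority"):
    """Hypothetical helper: return (run_calculator, warn_designs_differ)."""
    # Assumption: "Non-inferiority" and "noninferiority" name the same design.
    designs = {
        d.strip().lower().replace("-", "") for d in (section_4_design, user_design)
    }
    # Non-inferiority from either source rules out the calculator.
    run_calculator = "noninferiority" not in designs
    # Two distinct values mean Section 4 and the user's answer disagree.
    warn_designs_differ = len(designs) > 1
    return run_calculator, warn_designs_differ


# Section 4 says non-inferiority, user kept the superiority default.
print(plan_calculation("Non-inferiority"))  # (False, True)
```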

**BEFORE running the calculator, display this message to the user:**

```
🔬 Calculating Sample Size

Running statistical power calculation with your parameters...

This will:
• Calculate the required sample size per arm
• Adjust for expected dropout rate
• Generate detailed assumptions for the statistical section
• Save results to waypoints/02_sample_size_calculation.json

Please wait while the calculation completes.
```

**For continuous endpoints:**

```bash
python scripts/sample_size_calculator.py \
  --type continuous \
  --effect-size [user provided value] \
  --std-dev [user provided value] \
  --alpha [user provided or 0.05] \
  --power [user provided or 0.80] \
  --dropout [user provided or 0.15] \
  --design superiority \
  --output waypoints/02_sample_size_calculation.json
```

**For binary endpoints:**

```bash
python scripts/sample_size_calculator.py \
  --type binary \
  --p1 [control proportion] \
  --p2 [treatment proportion] \
  --alpha [user provided or 0.05] \
  --power [user provided or 0.80] \
  --dropout [user provided or 0.15] \
  --design superiority \
  --output waypoints/02_sample_size_calculation.json
```

**AFTER running the calculator successfully, display this message to the user:**

```
✅ Sample Size Calculation Complete

Results:
• Sample Size Per Arm: [n_per_arm from calculation]
• Total Sample Size (Unadjusted): [n_total from calculation]
• Adjusted for Dropout ([dropout]%): [adjusted_n_total from calculation]
• Final Enrollment Target: [adjusted_n_total] participants

These results will be incorporated into Section 9.2 (Sample Size Determination) of the protocol.
```

#### 2.5 Read Calculation Results

If script succeeds:
- Read `waypoints/02_sample_size_calculation.json`
- Extract:
  - Endpoint type
  - Sample size per arm (n_per_arm)
  - Total sample size (n_total)
  - All input assumptions (effect_size, std_dev or p1/p2, alpha, power, dropout)
  - Adjusted sample size accounting for dropout

If script fails:
- Use pattern-based approach: Look at similar trials from Step 1 research, use their enrollment numbers
- Do not use a `waypoints/02_sample_size_calculation.json` left from an earlier run. Wherever later instructions in this file use the calculation results or that file, use the enrollment target from similar trials instead; wherever they report the calculation as completed or the file as created, say the calculation was not performed (in Step 6, set `sample_size_calculated` to false).
- Add prominent disclaimer: "Sample size calculation could not be performed. Enrollment target based on similar trials: [NCT numbers]. Requires biostatistician review and validation."
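
A minimal sketch of the two branches. The helper name `resolve_enrollment` and its parameters are hypothetical.

```python
import json
from pathlib import Path


def resolve_enrollment(script_succeeded, results_path, similar_target, nct_ids):
    """Hypothetical helper: choose the source of the enrollment target."""
    if script_succeeded:
        results = json.loads(Path(results_path).read_text(encoding="utf-8"))
        return {
            "calculation_results": results,
            "sample_size_calculated": True,
            "disclaimer": None,
        }

    # The results file is never opened here, so a stale copy cannot leak in.
    return {
        "enrollment_target": similar_target,
        "sample_size_calculated": False,
        "disclaimer": (
            "Sample size calculation could not be performed. "
            f"Enrollment target based on similar trials: {', '.join(nct_ids)}. "
            "Requires biostatistician review and validation."
        ),
    }
```

Branching on the outcome of this run, not on whether the file exists, is what keeps results from an earlier run out of the protocol.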

### Step 3: Read Protocol Template and Shared Guidance

1. Read `waypoints/intervention_metadata.json` to get the `protocol_template` and `template_source` field values
2. **Read the protocol template file:**
   - The path is stored in `protocol_template` field (could be `assets/[name].md` OR a user-provided path)
   - Read the file at that path (focus on Sections 8-11)
   - Note: The `template_source` field indicates whether this is `"directory"` or `"user_provided"` (for logging/debugging only)
3. Read `waypoints/02_protocol_foundation.md` and `waypoints/03_protocol_intervention.md` to understand existing context (especially study design, endpoints, population, and Schedule of Activities)

**Internalize:**
- Template structure for Sections 8-11
- Content depth targets from shared guidance
- Sample size calculation results (from Step 2)
- Quality principles (comprehensive over brief, specific over generic)

### Step 4: Synthesize Operations and Statistics Content

Generate Sections 8-11 following template structure, adapted for this specific intervention and indication.

**Use data from:**
- Sample size calculation results (`waypoints/02_sample_size_calculation.json`)
- Intervention metadata
- Phase 1 clinical research summary
- Existing protocol draft (Sections 1-8)

**Follow guidance from:**
- Selected protocol template from Step 3 (structure, regulatory requirements)

---

## Section Generation Instructions

### Section 8: STUDY ASSESSMENTS AND PROCEDURES (800 lines)

#### 8.1 Efficacy Assessments (100 lines)

**Primary Endpoint Measurement** (40 lines):
- Endpoint name: [From Section 3]
- Detailed description of measurement procedure
- Instrument or scale used: Include name, range, clinically meaningful difference
  - If validated scale: Cite validation reference, describe domains
  - If clinical measurement: Describe procedure in detail
- Timing of assessments: Reference Schedule of Activities (Section 2.3)
- Who performs assessment: Trained investigator, blinded assessor, central reader, participant self-report
- Standardization procedures: Training requirements, quality control procedures, calibration (for devices)
- Data collection: Source documents, eCRF entry

**Secondary Endpoint Measurements** (60 lines):

For EACH secondary endpoint (2-5 endpoints):
- Endpoint name: [From Section 3]
- Measurement procedure: Similar detail as primary
- Validated instrument specification: Name, version, scoring
- Timing: Per SoA
- Assessor: Who performs
- Quality control

**Common validated instruments** (examples - use appropriate for indication):
- Quality of life: EQ-5D-5L, EORTC QLQ-C30, SF-36
- Symptom scales: Disease-specific scales
- Functional assessments: Karnofsky, ECOG, Barthel Index
- Cognitive assessments: MMSE, MoCA
- Imaging criteria: RECIST v1.1 for solid tumors, Lugano for lymphoma

#### 8.2 Safety and Other Assessments (200 lines)

**Laboratory Tests** (60 lines):
- Timing: Reference Schedule of Activities
- Hematology specifications:
  - Complete blood count (CBC) with differential
  - Parameters: WBC, RBC, hemoglobin, hematocrit, platelets, ANC, lymphocytes, monocytes, eosinophils, basophils
  - Method: Automated hematology analyzer
  - Fasting: Not required
- Chemistry panel specifications:
  - Comprehensive metabolic panel
  - Parameters: Sodium, potassium, chloride, CO2, glucose, BUN, creatinine, calcium, albumin, total protein, alkaline phosphatase, ALT, AST, total bilirubin
  - Additional: Creatinine clearance (calculated by Cockcroft-Gault equation)
  - Fasting: Specify if required for glucose
- Coagulation (if relevant): PT/INR, aPTT
- Urinalysis (if relevant): Dipstick or microscopic
- Disease-specific labs: Thyroid function, cardiac biomarkers, tumor markers, etc.
- Sample handling: Collection, processing, storage, shipping to central lab
- Reference ranges: Local lab normal ranges
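
A minimal sketch of the Cockcroft-Gault calculation listed under the chemistry panel, assuming serum creatinine in mg/dL and weight in kg. The protocol should state which body weight applies (actual, ideal, or adjusted). The function name and example values are hypothetical.

```python
def cockcroft_gault(age_years, weight_kg, serum_creatinine_mg_dl, female):
    """Hypothetical helper: estimated creatinine clearance in mL/min."""
    # Assumption: weight_kg is whichever body weight the protocol specifies.
    clearance = (140 - age_years) * weight_kg / (72 * serum_creatinine_mg_dl)
    # The equation applies a 0.85 factor for female participants.
    return clearance * 0.85 if female else clearance


# Illustrative participant: 60 years, 72 kg, creatinine 1.0 mg/dL.
print(round(cockcroft_gault(60, 72, 1.0, female=False), 1))  # 80.0
print(round(cockcroft_gault(60, 72, 1.0, female=True), 1))   # 68.0
```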

**Imaging** (40 lines):
- Modality: CT, MRI, PET, X-ray, ultrasound
- Anatomical coverage: Chest/abdomen/pelvis, brain, etc.
- Protocol specifications: Contrast vs non-contrast, slice thickness, image acquisition parameters
- Timing: Per Schedule of Activities
- Quality control: Central imaging review (if applicable)
- Assessment criteria: RECIST v1.1, modified RECIST, WHO criteria
- Image storage: PACS, DICOM format

**Physical Examinations** (30 lines):
- Complete physical examination: Baseline and final visit - all body systems
- Directed physical examination: Interim visits - focus on intervention-related findings
- Components: General appearance, vital signs, HEENT, cardiovascular, pulmonary, abdominal, neurological, musculoskeletal, skin
- Disease-specific exams: Tumor measurements, neurological exam, etc.

**Vital Signs** (20 lines):
- Parameters: Blood pressure, heart rate, respiratory rate, temperature, oxygen saturation
- Measurement procedures: Position (seated, supine), rest period before measurement, equipment specifications
- Timing: Per SoA
- Clinically significant changes: Define thresholds requiring action

**Electrocardiogram (ECG)** (if required) (30 lines):
- Type: 12-lead ECG
- Timing: Per SoA
- Interpretation: Investigator interpretation, central reading (if applicable)
- QTc calculation: Specify formula (Fridericia, Bazett)
- QTc prolongation criteria: Define threshold for concern (e.g., QTc >480 ms or increase >60 ms from baseline)
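
A minimal sketch of both corrections and the example thresholds above, assuming QT in milliseconds and the RR interval derived from heart rate. The function names and ECG values are hypothetical.

```python
def qtc(qt_ms, heart_rate_bpm, formula="fridericia"):
    """Hypothetical helper: heart-rate-corrected QT interval in ms."""
    rr_seconds = 60 / heart_rate_bpm
    # Fridericia divides by the cube root of RR, Bazett by the square root.
    exponent = {"fridericia": 1 / 3, "bazett": 1 / 2}[formula]
    return qt_ms / rr_seconds**exponent


def qtc_of_concern(qtc_ms, baseline_qtc_ms, limit_ms=480, increase_ms=60):
    """Hypothetical helper: True if either example threshold is exceeded."""
    return qtc_ms > limit_ms or qtc_ms - baseline_qtc_ms > increase_ms


# Illustrative ECG: QT 400 ms at 75 bpm.
print(round(qtc(400, 75, "fridericia"), 1))  # 430.9
print(round(qtc(400, 75, "bazett"), 1))      # 447.2
```

The two formulas agree only at 60 bpm, so baseline and follow-up values should use the same one.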

**Cardiac Assessments** (if required) (30 lines):
- Echocardiogram or MUGA scan
- Left ventricular ejection fraction (LVEF)
- Timing: Per SoA
- LVEF decline criteria: Define threshold for dose modification or discontinuation

**Disease-Specific Assessments** (30 lines):
- Tumor measurements: Bidimensional (WHO criteria) or unidimensional (RECIST)
- Symptom scores: Disease-specific validated scales
- Functional assessments: ADL, IADL
- Other disease-specific measures

**Quality Control for All Assessments** (20 lines):
- Training of assessors: Required training, certification
- Standard operating procedures: SOPs for each assessment
- Calibration: Equipment calibration schedules
- Data quality checks: Range checks, consistency checks
- Central review: Specify assessments requiring central review

---

#### 8.3 Adverse Events and Serious Adverse Events (300 lines)

**CRITICAL: Generate ALL subsections 8.3.1-8.3.9 with complete regulatory definitions.**

**8.3.1 Definition of Adverse Events (AE)** (20 lines):
- ICH-GCP definition: Any untoward medical occurrence in a participant administered a pharmaceutical product or medical device, whether or not related to treatment. Includes unfavorable signs, symptoms, or disease temporally associated with intervention use.
- Examples in this study context: [List 5-10 anticipated AEs based on intervention]
- Distinguish AEs from expected disease symptoms: [Specify how to differentiate]
- Pre-existing conditions: Worsening = AE

**8.3.2 Definition of Serious Adverse Events (SAE)** (20 lines):
- Regulatory definition per 21 CFR 312.32 (drugs) or 21 CFR 812.3(s) (devices)
- SAE criteria (any one of):
  1. Death
  2. Life-threatening
  3. Hospitalization (new or prolonged)
  4. Persistent/significant disability
  5. Congenital anomaly/birth defect
  6. Important medical event requiring intervention
- Exclusions: Planned protocol hospitalizations, elective procedures, social admissions
- Examples: [List 5-10 potential SAEs for this intervention]

**8.3.3 Classification of an Adverse Event** (100 lines):

*8.3.3.1 Severity of Event* (30 lines):
- CTCAE v5.0 grading system (Common Terminology Criteria for Adverse Events)
- **Grade 1 (Mild):** Asymptomatic/mild; no intervention; [2-3 examples for intervention]
- **Grade 2 (Moderate):** Minimal intervention indicated; limiting instrumental ADL; [2-3 examples]
- **Grade 3 (Severe):** Medically significant; hospitalization/disabling; limiting self-care ADL; [2-3 examples]
- **Grade 4 (Life-threatening):** Urgent intervention indicated; [2-3 examples]
- **Grade 5 (Death):** Death related to AE

**Important:** Severity (Grade) ≠ Seriousness (SAE). Example: Grade 1 reaction requiring hospitalization = SAE.

**CTCAE reference:** https://ctep.cancer.gov/protocoldevelopment/electronic_applications/ctc.htm

*8.3.3.2 Relationship to Study Intervention* (30 lines):

**5-point attribution scale:**
- **Not Related:** Clearly explained by other causes; [1 example]
- **Unlikely:** Doubtfully related; alternatives more likely; [1 example]
- **Possible:** Reasonable temporal relationship but other factors possible; [1 example]
- **Probable:** Likely related; alternatives less likely; [1 example]
- **Definite:** Clear temporal relationship, known pattern, no other explanation; [1 example]

**Assessment:** Investigator assesses each AE; document rationale; when uncertain, use "Possible" or "Probable"

**Reporting:** Related = Possible/Probable/Definite; Unrelated = Not Related/Unlikely; Unexpected related SAEs require expedited FDA reporting

*8.3.3.3 Expectedness* (20-40 lines):
- **Expected:** Listed in Investigator's Brochure, device labeling/IFU, Protocol Section 3.3, or FDA-approved labeling
- **Unexpected:** Not listed OR greater severity/frequency/different body system than listed

**SUSAR:** Suspected Unexpected Serious Adverse Reaction = Unexpected + Related + Serious (requires expedited FDA/IRB reporting)

**Reference documents for this study:** [List specific IB, device labeling, Protocol Section 3.3]
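
A minimal sketch of how attribution, expectedness, and seriousness combine into the SUSAR definition, assuming the investigator and sponsor have already made each judgment. The helper name `is_susar` is hypothetical.

```python
RELATED = {"Possible", "Probable", "Definite"}
UNRELATED = {"Not Related", "Unlikely"}


def is_susar(serious, expected, attribution):
    """Hypothetical helper: Unexpected + Related + Serious."""
    if attribution not in RELATED | UNRELATED:
        raise ValueError(f"unknown attribution: {attribution!r}")
    # CTCAE grade is not an input: severity and seriousness are separate.
    return serious and not expected and attribution in RELATED


print(is_susar(serious=True, expected=False, attribution="Possible"))  # True
print(is_susar(serious=True, expected=False, attribution="Unlikely"))  # False
```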

**8.3.4 Time Period and Frequency for Event Assessment and Follow-Up** (50 lines):

**AE Collection Start:**
- AE collection begins: At time of informed consent OR at first dose of study intervention (specify)
- Pre-treatment AEs: AEs occurring after consent but before first dose are captured as baseline conditions (medical history)

**AE Collection End:**
- For drugs: AE collection ends 30 days after last dose of study intervention
- For devices: AE collection may extend longer (specify: 90 days, 6 months, or through final visit) depending on device type and potential for late effects
- For long-acting agents or biologics: May extend AE collection period (specify)
- SAEs: Continue to collect SAEs beyond 30-day period if related to study intervention

**Frequency of Assessment:**
- At each study visit per Schedule of Activities (Section 2.3)
- Continuous: Participants instructed to report new symptoms immediately between visits (provide contact information)
- Elicited by investigator: "Have you had any health problems since your last visit?"
- Volunteered by participant: Any symptoms volunteered by participant

**Follow-Up:**
- AEs followed until: Resolution, stabilization, or determination that event is unlikely to resolve (chronic condition)
- Ongoing AEs at study completion: Continue follow-up until resolution or for 30 days after last dose (minimum)
- SAEs: Follow until resolution or stabilization

**Late-Onset Events:**
- Events occurring after 30-day follow-up: If participant contacts site with event potentially related to intervention, report as AE
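
A minimal sketch of the collection window described in this subsection, assuming the 30-day period includes day 30 and that `related` covers any potentially related event. The helper name, return labels, and dates are hypothetical.

```python
from datetime import date, timedelta


def classify_timing(onset, first_dose, last_dose, related, window_days=30):
    """Hypothetical helper: decide how an event is captured from its onset date."""
    if onset < first_dose:
        return "medical history"
    # last_dose is None while the participant is still on study intervention.
    # Assumption: the final day of the window is included.
    if last_dose is None or onset <= last_dose + timedelta(days=window_days):
        return "collect"
    # After the window, only potentially related events are collected.
    return "collect" if related else "outside window"


start, last = date(2024, 1, 10), date(2024, 3, 1)  # illustrative dates
print(classify_timing(date(2024, 3, 31), start, last, related=False))  # collect
print(classify_timing(date(2024, 4, 1), start, last, related=False))   # outside window
```

For devices, long-acting agents, or biologics, `window_days` would take the longer period the protocol specifies.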

**8.3.5 Adverse Event Reporting** (50 lines):

**Participant Responsibility:**
- Participants instructed to report all new symptoms, health problems, or changes in health status immediately
- Contact information: 24/7 contact number provided on wallet card

**Site Responsibility:**
- Document ALL AEs in participant's medical record (source documentation)
- Record AEs in electronic Case Report Form (eCRF)
- Timeframe: Within 24 hours of becoming aware of AE

**AE Documentation (for each AE):**
- AE term: Use participant's words, then translate to medical terminology
- Start date: Date AE first occurred or was first observed
- Stop date: Date AE resolved or stabilized
- Severity: CTCAE Grade (1-5)
- Seriousness: SAE criteria met (Yes/No)
- Relationship: Attribution (Not Related, Unlikely, Possible, Probable, Definite)
- Action taken: Intervention held, dose reduced, discontinued, none, etc.
- Outcome: Resolved, resolved with sequelae, ongoing, fatal
- Treatment: Medications or interventions given for AE
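
One possible way to model these fields with basic consistency checks. The class, field names, and query wording are hypothetical, not an eCRF specification; the checks follow from the definitions in 8.3.2 and 8.3.3.

```python
from dataclasses import dataclass
from datetime import date
from typing import Optional

RELATIONSHIPS = ("Not Related", "Unlikely", "Possible", "Probable", "Definite")


@dataclass
class AdverseEvent:
    """Hypothetical record holding the documentation fields for one AE."""

    term: str
    start_date: date
    stop_date: Optional[date]  # None while the AE is ongoing
    grade: int                 # CTCAE Grade 1-5
    serious: bool
    relationship: str
    action_taken: str
    outcome: str
    treatment: str

    def queries(self):
        """Return data queries for out-of-range or inconsistent entries."""
        found = []
        if self.grade not in range(1, 6):
            found.append("grade must be 1-5")
        if self.relationship not in RELATIONSHIPS:
            found.append("unknown relationship")
        if self.stop_date is not None and self.stop_date < self.start_date:
            found.append("stop date precedes start date")
        fatal = self.outcome.lower() == "fatal"
        # Grade 5 is death related to the AE, so it should match a fatal outcome.
        if fatal != (self.grade == 5):
            found.append("Grade 5 and fatal outcome must agree")
        # Death is an SAE criterion.
        if fatal and not self.serious:
            found.append("fatal outcome must be serious")
        return found
```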

**MedDRA Coding:**
- All AEs coded using Medical Dictionary for Regulatory Activities (MedDRA) version [specify version, e.g., 25.1]
- Lowest Level Term (LLT) and Preferred Term (PT) assigned
- System Organ Class (SOC) assigned for analysis

**Routine Submission to Sponsor:**
- Non-serious AEs: Reported to sponsor per scheduled data transmission (typically weekly or monthly)
- Sponsor monitors AE data for trends and signals

**8.3.6 Serious Adverse Event Reporting** (80 lines):

**IMMEDIATE Reporting Requirements:**

**To Sponsor:**
- Timeframe: Within 24 hours of site becoming aware that AE meets SAE criteria
- Method: Phone call or email to sponsor safety contact (provide contact information)
- Initial report: May be preliminary if full information not yet available
- Follow-up report: Complete SAE report form within 24-48 hours
- Ongoing follow-up: Updates as new information becomes available until resolution

**SAE Report Form Contents:**
- Participant information: Study ID, initials, age, sex
- SAE details: Event term, start/stop dates, outcome
- Seriousness criteria: Which SAE criterion met (death, life-threatening, hospitalization, etc.)
- Severity: CTCAE grade
- Relationship to intervention: Attribution
- Expectedness: Expected vs unexpected
- Action taken with intervention: Held, reduced, discontinued, none
- Concomitant medications and procedures
- Investigator narrative: Description of event, clinical course, outcome

**To IRB:**
- Timeframe: Per IRB requirements (typically within 5-10 calendar days for unexpected related SAEs)
- Method: IRB submission portal or email
- Events reportable to IRB: Unexpected + Related SAEs, deaths, protocol deviations involving increased risk
- Annual report: Summary of all SAEs in annual continuing review

**To FDA (Sponsor Responsibility):**
- Sponsor submits IND Safety Reports (for drugs, 21 CFR 312.32) or IDE reports (for devices, 21 CFR 812.150)
- Fatal or life-threatening unexpected related SAEs: 7 calendar days (initial report), 15 days (follow-up)
- Other unexpected related SAEs: 15 calendar days
- Annual report: Summary of SAEs in IND/IDE annual report
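
A minimal sketch of the 7-day and 15-day initial report deadlines, for drug (IND) studies only. The caller passes the date the applicable clock starts (`day_zero`); confirm what starts each clock against 21 CFR 312.32. The helper name and dates are hypothetical.

```python
from datetime import date, timedelta


def ind_initial_report_due(day_zero, unexpected, related, fatal_or_life_threatening):
    """Hypothetical helper: due date for an SAE's initial IND safety report."""
    # Only unexpected related SAEs follow the expedited timelines listed here.
    if not (unexpected and related):
        return None
    # Calendar days, so weekends and holidays count.
    days = 7 if fatal_or_life_threatening else 15
    # day_zero is the date the applicable reporting clock starts.
    return day_zero + timedelta(days=days)


print(ind_initial_report_due(date(2024, 6, 3), True, True, True))   # 2024-06-10
print(ind_initial_report_due(date(2024, 6, 3), True, True, False))  # 2024-06-18
```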

**Expedited Reporting (SUSARs):**
- Suspected Unexpected Serious Adverse Reactions (SUSARs): Serious + Unexpected + Related
- Reported by sponsor to FDA within regulatory timeframes
- Investigators at all sites notified of SUSARs

**Follow-Up Reports:**
- Submit follow-up SAE reports as new information becomes available
- Final report when SAE resolves or stabilizes

**8.3.7 Reporting Events to Participants** (30 lines):

**When to Inform Participants:**
- New safety information emerges that may affect risk/benefit or willingness to participate
- SUSAR occurs at this site or other sites
- Protocol amended to address new risks

**Process:**
- Investigator notifies participants of new safety information
- Provide written summary of new information
- Allow participants to ask questions
- Document notification in study records

**Consent Form Updates:**
- If new risks identified, informed consent form amended
- Amendment submitted to IRB for approval
- Re-consent process required for currently enrolled participants
- New participants sign updated consent form

**Participant Right to Withdraw:**
- Participants always have right to withdraw from study
- New safety information may prompt some participants to withdraw

**8.3.8 Events of Special Interest** (30 lines):

**Intervention-Specific Events Requiring Special Monitoring:**

**For drugs/biologics:**
- Infusion reactions: Hypersensitivity, cytokine release syndrome
- Immune-related AEs (for immunotherapy): Pneumonitis, colitis, hepatitis, endocrinopathies, dermatitis, neuropathies
- Organ-specific toxicities: Cardiotoxicity, nephrotoxicity, hepatotoxicity, neurotoxicity
- Hypersensitivity reactions: Anaphylaxis, severe allergic reactions
- Tumor lysis syndrome (for oncology interventions)

**For devices:**
- Device malfunctions: Any failure of device to operate as intended
- Device migration or displacement
- Device fracture or breakage
- Infections related to device: Surgical site infections, device-related infections
- Need for device removal or revision
- Thrombosis or embolism related to device

**Reporting and Management:**
- All events of special interest reported to sponsor within 24 hours
- Follow protocol-specific management algorithms (reference Section 7.2 for dose modifications)
- **For devices:** Device malfunctions reported to sponsor and manufacturer immediately; may require device return for analysis
- Document detailed description, management, and outcome

**8.3.9 Reporting of Pregnancy** (40 lines):

**All Pregnancies Reported Immediately:**
- Pregnancy in female participant
- Pregnancy in partner of male participant

**Detection:**
- Pregnancy testing per Schedule of Activities: Serum β-hCG at screening, urine pregnancy tests at subsequent visits for women of childbearing potential (WOCBP)
- Participant self-report: Any missed menstrual period or suspected pregnancy reported immediately

**Reporting:**
- Report pregnancy to sponsor within 24 hours of awareness
- Pregnancy report form: Estimated date of conception, estimated due date, pregnancy test result

**Study Intervention:**
- Intervention discontinued immediately upon pregnancy confirmation
- No further doses administered

**Follow-Up:**
- Follow pregnancy to outcome: Live birth, miscarriage, elective termination, ectopic pregnancy, stillbirth
- Outcome report: Include pregnancy outcome, complications, birth defects (if any)
- Infant follow-up: Obtain information on infant health at birth (if participant consents)
- Timeframe: Follow through delivery and obtain outcome information

**Partner Pregnancies:**
- Male participants must report if their partner becomes pregnant during study
- Report to sponsor within 24 hours
- Follow to outcome

**Pregnancy Registry (if applicable):**
- If pregnancy registry exists for intervention, provide information to participant
- Encourage participation in registry (voluntary)

---

#### 8.4 Unanticipated Problems (40 lines)

**Definition of Unanticipated Problems Involving Risks (per OHRP/FDA):**

An unanticipated problem involving risks to participants or others is any incident, experience, or outcome that meets ALL of the following criteria:
1. **Unexpected:** Not described in terms of nature, severity, or frequency in protocol, consent form, investigator brochure, or device labeling
2. **Related or possibly related** to participation in research
3. **Suggests that research places participants or others at greater risk** of harm than previously known or recognized

**Examples:**
- Cluster of similar AEs suggesting increased risk
- Single occurrence of serious injury that was not anticipated
- Protocol deviation that increases risk to participants
- Breach of confidentiality
- Loss of study drug/device
- Complaint from participant about research conduct raising safety concerns
- Error in informed consent process affecting participant rights/welfare

**Not Unanticipated Problems:**
- Individual SAEs that are expected and consistent with known risks (these are just SAEs, not UPs)
- Protocol deviations that do not increase risk or affect participant rights

**Reporting:**
- To IRB: Report to IRB within timeframe specified by IRB (typically 5-10 days)
- To Sponsor: Report to sponsor within 24 hours
- To FDA: Sponsor determines if FDA reporting required

**Documentation:**
- Description of unanticipated problem
- Analysis of how it meets UP criteria
- Actions taken to prevent recurrence
- Impact on research and participants
- Protocol amendments or corrective actions implemented

---

### Section 9: STATISTICAL CONSIDERATIONS (600 lines)

**Use sample size calculation results from Step 2 (`waypoints/02_sample_size_calculation.json`) throughout this section.**

#### 9.1 Statistical Hypotheses (30 lines)

**For Primary Endpoint:**
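- Null hypothesis (H0): [State null hypothesis, typically "There is no difference between [intervention] and [control] in [primary endpoint]" for superiority, or "[Intervention] is worse than [control] by at least the non-inferiority margin" for non-inferiority]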
- Alternative hypothesis (Ha or H1): [State alternative, typically "There is a difference between [intervention] and [control] in [primary endpoint]" for superiority, or "[Intervention] is non-inferior to [control]" for non-inferiority]
- One-sided vs two-sided testing: State whether testing is one-sided or two-sided (typically two-sided for superiority, one-sided for non-inferiority)
- Alpha level: 0.05 (two-sided) or 0.025 (one-sided)
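
As a sketch for a continuous endpoint, assume higher values are better, $\mu_T$ and $\mu_C$ are the intervention and control means, and $\Delta > 0$ is the non-inferiority margin (all three symbols are introduced here for illustration):

$$
\begin{aligned}
\text{Superiority (two-sided):} \quad & H_0: \mu_T - \mu_C = 0, & & H_1: \mu_T - \mu_C \neq 0 \\
\text{Non-inferiority (one-sided):} \quad & H_0: \mu_T - \mu_C \le -\Delta, & & H_1: \mu_T - \mu_C > -\Delta
\end{aligned}
$$

Rejecting the non-inferiority null at one-sided 0.025 corresponds to the lower limit of the two-sided 95% confidence interval for $\mu_T - \mu_C$ lying above $-\Delta$. The signs reverse when lower values are better.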

**If Multiple Primary Endpoints:**
- State hypotheses for each
- Specify multiplicity adjustment (see Section 10.4.2)

**For Key Secondary Endpoints (if formal testing planned):**
- State hypotheses
- Specify if testing is conditional on primary endpoint significance
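
One common form of conditional testing is a fixed-sequence procedure, sketched here as an option rather than a requirement. It assumes the endpoint order is prespecified; the helper name, endpoint labels, and p-values are hypothetical.

```python
def fixed_sequence(ordered_p_values, alpha=0.05):
    """Hypothetical helper: test in order at full alpha, stop at the first failure."""
    results = {}
    gate_open = True
    for endpoint, p_value in ordered_p_values:
        if not gate_open:
            results[endpoint] = "not formally tested"
        elif p_value <= alpha:
            results[endpoint] = "significant"
        else:
            results[endpoint] = "not significant"
            gate_open = False  # later endpoints become descriptive only
    return results


# Illustrative p-values in prespecified order.
print(fixed_sequence([("primary", 0.01), ("key_1", 0.08), ("key_2", 0.001)]))
```

Here `key_2` is not formally tested despite its small p-value, because `key_1` failed first.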

#### 9.2 Sample Size Determination (150 lines)

**Use exact values from `waypoints/02_sample_size_calculation.json`.**

**Paragraph 1: Primary Endpoint for Sample Size** (15-20 lines):
- The sample size calculation is based on the primary efficacy endpoint: [Endpoint name from Section 4]
- Endpoint type: [Continuous/Binary/Time-to-event]

**Paragraph 2: Detailed Assumptions and Calculations** (80 lines):

**For Continuous Endpoints:**
- Primary endpoint: [Specify, e.g., "Mean change from baseline in systolic blood pressure at 6 months"]
- Expected mean difference between groups: [X] units [From calculation: effect_size]
  - Based on: [Cite 2-3 similar trials from Step 1 research that informed this assumption]
- Common standard deviation: [Y] units [From calculation: std_dev]
  - Based on: [Cite similar trials]
- Statistical test: Two-sample t-test or ANCOVA adjusting for baseline
- Two-sided alpha: [From calculation: alpha, typically 0.05]
- Power: [From calculation: power, typically 0.80 or 80%]
- Allocation ratio: 1:1 [or specify different ratio]
- Sample size formula: [Specify formula or software]
- Calculated sample size per arm: [n_per_arm from calculation]
- Total sample size (both arms): [n_total from calculation]
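
A minimal cross-check using the normal approximation for two independent means, assuming 1:1 allocation, a common SD, and a superiority design. The calculator script may use a different method (such as the t distribution), so its values take precedence. The function name is hypothetical; the inputs are the example values from step 2.3.

```python
import math
from statistics import NormalDist


def n_per_arm_continuous(effect_size, std_dev, alpha=0.05, power=0.80):
    """Hypothetical helper: normal-approximation N per arm for two means."""
    z_alpha = NormalDist().inv_cdf(1 - alpha / 2)  # two-sided alpha
    z_power = NormalDist().inv_cdf(power)
    # Assumption: 1:1 allocation and equal SD in both arms.
    n = 2 * (z_alpha + z_power) ** 2 * (std_dev / effect_size) ** 2
    return math.ceil(n)


# 5 mmHg difference, SD 15 mmHg.
print(n_per_arm_continuous(5, 15))  # 142
```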

**For Binary Endpoints:**
- Primary endpoint: [Specify, e.g., "Proportion of participants achieving treatment success at 6 months"]
- Expected proportion in control group (P1): [From calculation: p1]
  - Based on: [Cite 2-3 similar trials]
- Expected proportion in treatment group (P2): [From calculation: p2]
  - Based on: [Cite similar trials]
- Absolute difference (P2 - P1): [Calculate and state]
- Statistical test: Chi-square test or Fisher's exact test
- Two-sided alpha: [From calculation: alpha, typically 0.05]
- Power: [From calculation: power, typically 0.80 or 80%]
- Allocation ratio: 1:1 [or specify different ratio]
- Sample size formula: [Specify formula or software]
- Calculated sample size per arm: [n_per_arm from calculation]
- Total sample size (both arms): [n_total from calculation]
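
A minimal cross-check using the normal approximation for two proportions (pooled variance under the null, no continuity correction), assuming 1:1 allocation and a superiority design. The calculator script may use another formula, so its values take precedence. The function name is hypothetical; the inputs are the example values from step 2.3.

```python
import math
from statistics import NormalDist


def n_per_arm_binary(p1, p2, alpha=0.05, power=0.80):
    """Hypothetical helper: normal-approximation N per arm for two proportions."""
    z_alpha = NormalDist().inv_cdf(1 - alpha / 2)  # two-sided alpha
    z_power = NormalDist().inv_cdf(power)
    p_bar = (p1 + p2) / 2  # assumption: 1:1 allocation
    sd_null = math.sqrt(2 * p_bar * (1 - p_bar))       # pooled, under H0
    sd_alt = math.sqrt(p1 * (1 - p1) + p2 * (1 - p2))  # unpooled, under Ha
    n = (z_alpha * sd_null + z_power * sd_alt) ** 2 / (p2 - p1) ** 2
    return math.ceil(n)


# 60% success in control, 75% in treatment.
print(n_per_arm_binary(0.60, 0.75))  # 152
```

Fisher's exact test is more conservative than this approximation and typically needs a larger sample.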

**For Time-to-Event Endpoints (if applicable):**
- Primary endpoint: [Specify]
- Median time in control group: [M1] months
- Median time in treatment group: [M2] months
- Hazard ratio (HR, treatment vs control): [Calculate from medians; HR = M1 / M2 if event times are exponential]
- Statistical test: Log-rank test
- Accrual period: [X] months
- Follow-up period: [Y] months
- Number of events required: [Calculated number]
- Calculated sample size per arm: [n_per_arm]
- Total enrollment target: [n_total]
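
A rough sketch of how these quantities relate, using Schoenfeld's approximation for the event count. It assumes exponential event times, uniform accrual, 1:1 allocation, and no dropout, and it does not replace biostatistician review. The function names and inputs are hypothetical.

```python
import math
from statistics import NormalDist


def events_required(m1, m2, alpha=0.05, power=0.80):
    """Hypothetical helper: Schoenfeld event count for a 1:1 log-rank test."""
    hazard_ratio = m1 / m2  # assumption: exponential event times
    z = NormalDist().inv_cdf(1 - alpha / 2) + NormalDist().inv_cdf(power)
    return math.ceil(4 * z**2 / math.log(hazard_ratio) ** 2)


def event_probability(median, accrual, follow_up):
    """Hypothetical helper: chance of an event by study end, uniform accrual."""
    rate = math.log(2) / median
    # Average survival over follow-up times from follow_up to accrual + follow_up.
    mean_survival = (
        math.exp(-rate * follow_up) - math.exp(-rate * (accrual + follow_up))
    ) / (rate * accrual)
    return 1 - mean_survival


def n_per_arm_time_to_event(m1, m2, accrual, follow_up):
    """Hypothetical helper: N per arm needed to observe the required events."""
    p1 = event_probability(m1, accrual, follow_up)
    p2 = event_probability(m2, accrual, follow_up)
    # With n per arm, expected events are n * (p1 + p2).
    return math.ceil(events_required(m1, m2) / (p1 + p2))


# Illustrative: medians 12 and 16 months, 24-month accrual, 12-month follow-up.
print(events_required(12, 16))                  # 380
print(n_per_arm_time_to_event(12, 16, 24, 12))  # 280
```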

**Paragraph 3: Adjustment for Dropout** (30-40 lines):
- Expected dropout rate: [From calculation: dropout, typically 15%]
  - Based on: [Cite similar trials showing dropout rates]
- Rationale: Account for participants lost to follow-up, withdrawals, and missing data
- Adjusted sample size per arm: [n_per_arm] / (1 - [dropout]) = [adjusted_n_per_arm]
- Total enrollment target: [adjusted_n_total]

**Formula shown:**
```
Adjusted N = N / (1 - dropout rate)
Adjusted N per arm = [n_per_arm] / (1 - [dropout]) = [adjusted_n_per_arm]
Total enrollment: [adjusted_n_total]
```
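
The adjustment can be sketched as follows, assuming two equally sized arms; the function name and the starting value of 63 per arm are hypothetical.

```python
from fractions import Fraction
from math import ceil


def adjust_for_dropout(n_per_arm, dropout, arms=2):
    """Hypothetical helper: returns (adjusted n per arm, total enrollment)."""
    # Exact fractions avoid rounding up an extra participant due to float error
    retention = 1 - Fraction(str(dropout))
    adjusted = ceil(n_per_arm / retention)
    return adjusted, adjusted * arms


# Assumed input: 63 evaluable participants per arm, 15% dropout
print(adjust_for_dropout(63, 0.15))  # (75, 150)
```

Dividing by the retention rate matters: multiplying by 1.15 would give 73 per arm, and 73 × 0.85 leaves about 62 completers, fewer than the 63 required.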

**Paragraph 4: Sensitivity Analyses** (40 lines):
- To assess robustness of sample size, calculations performed under alternative assumptions:

**Alternative Scenario 1: Lower effect size (20% reduction):**
- Effect size: [X * 0.8] [or P2-P1 reduced by 20%]
- Calculated N per arm: [Calculate alternative N]
- Interpretation: [State whether study still adequately powered]

**Alternative Scenario 2: Higher effect size (20% increase):**
- Effect size: [X * 1.2] [or P2-P1 increased by 20%]
- Calculated N per arm: [Calculate alternative N]
- Interpretation: [State increased power]

**Alternative Scenario 3: Higher variance (20% increase in SD):**
- Standard deviation: [Y * 1.2]
- Calculated N per arm: [Calculate alternative N]
- Interpretation: [State impact on power]

**Conclusion:** The proposed sample size is robust to moderate deviations from assumptions. If actual effect size or variance differs substantially from assumptions, study may be underpowered or overpowered.
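
For a continuous endpoint, each scenario yields two numbers worth reporting: the N it would require and the power retained at the planned N. A minimal sketch using the normal approximation; the helper names and base case (difference 5, SD 10) are assumptions.

```python
from math import ceil, sqrt
from statistics import NormalDist

Z = NormalDist()


def required_n(effect, sd, alpha=0.05, power=0.80):
    """Hypothetical helper: n per arm for two means, 1:1 allocation."""
    z_sum = Z.inv_cdf(1 - alpha / 2) + Z.inv_cdf(power)
    return ceil(2 * (sd * z_sum / effect) ** 2)


def power_at_n(effect, sd, n, alpha=0.05):
    """Approximate power at n per arm (ignores the negligible opposite tail)."""
    return Z.cdf(effect / (sd * sqrt(2 / n)) - Z.inv_cdf(1 - alpha / 2))


effect, sd = 5.0, 10.0  # assumed base case
planned_n = required_n(effect, sd)
scenarios = {
    "Base case": (effect, sd),
    "Effect -20%": (effect * 0.8, sd),
    "Effect +20%": (effect * 1.2, sd),
    "SD +20%": (effect, sd * 1.2),
}
for name, (e, s) in scenarios.items():
    print(name, required_n(e, s), round(power_at_n(e, s, planned_n), 2))
# Base case 63 0.8
# Effect -20% 99 0.61
# Effect +20% 44 0.92
# SD +20% 91 0.65
```

Under these assumed inputs, a 20% smaller effect drops power from 80% to about 61%.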

**Paragraph 5: Power for Secondary Endpoints** (20 lines):
- Sample size is powered for the primary efficacy endpoint only
- Secondary endpoints:
  - Expected to have [greater/similar/lower] effect sizes
  - Study may have [sufficient/insufficient] power to detect clinically meaningful differences in secondary endpoints
  - If power is limited, secondary endpoint analyses may be considered exploratory and hypothesis-generating
- Acknowledge that study is not formally powered for multiple comparisons across all secondary endpoints
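
One way to choose between "sufficient" and "insufficient" is to compute the minimum detectable difference at the planned N and compare it with the clinically meaningful difference. The sketch assumes a continuous secondary endpoint, the normal approximation, and an optional Bonferroni split of alpha; the function name and inputs are hypothetical.

```python
from math import sqrt
from statistics import NormalDist


def min_detectable_difference(sd, n_per_arm, alpha=0.05, power=0.80, n_tests=1):
    """Hypothetical helper: smallest mean difference detectable at the given power."""
    z = NormalDist()
    alpha_each = alpha / n_tests  # Bonferroni split (assumed adjustment)
    z_sum = z.inv_cdf(1 - alpha_each / 2) + z.inv_cdf(power)
    return z_sum * sd * sqrt(2 / n_per_arm)


# Assumed inputs: secondary endpoint SD 15, 63 participants per arm
print(round(min_detectable_difference(15, 63), 2))             # 7.49
print(round(min_detectable_difference(15, 63, n_tests=3), 2))  # 8.65
```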

**Paragraph 6: Justification and Biostatistician Review** (40 lines):
- Sample size assumptions informed by similar trials:
  - [NCT number and citation 1]
  - [NCT number and citation 2]
  - [NCT number and citation 3]
- Sample size calculation performed using [software, e.g., "nQuery version X", "PASS version X", "R statistical software", "SAS PROC POWER"]
- **IMPORTANT DISCLAIMER:** "Sample size calculations are preliminary and subject to biostatistician review and validation prior to study initiation. Final sample size may be adjusted based on updated assumptions or regulatory feedback."

#### 9.3 Populations for Analyses (50 lines):

Define each analysis population clearly:

**Intent-to-Treat (ITT) Population:**
- Definition: All randomized participants, analyzed according to treatment assignment as randomized, regardless of treatment actually received
- Inclusions: All participants who undergo randomization
- Exclusions: None
- Use: Primary population for efficacy analyses (preserves randomization; generally conservative for superiority trials, but not for non-inferiority or equivalence trials)

**Modified Intent-to-Treat (mITT) Population** (if applicable):
- Definition: All randomized participants who received at least one dose of study intervention
- Inclusions: Randomized participants with ≥1 dose
- Exclusions: Randomized but never dosed (e.g., consent withdrawal before dosing)
- Use: May be primary efficacy population if specified; supportive efficacy analysis
- Rationale: [If using mITT as primary, justify - e.g., "Participants never dosed have no opportunity to benefit"]

**Per-Protocol (PP) Population:**
- Definition: All participants who completed study per protocol without major protocol deviations
- Inclusions: Participants who meet all of the following:
  - Received ≥[X]% of planned intervention doses (e.g., ≥80%)
  - Completed all required efficacy assessments
  - Had no major protocol deviations affecting efficacy
- Exclusions: Participants with major protocol deviations (specify what constitutes major)
- Use: Supportive efficacy analysis (estimates the treatment effect among adherent participants; subject to selection bias because exclusions occur after randomization)

**Safety Population:**
- Definition: All participants who received at least one dose (or partial dose) of study intervention
- Analyzed according to treatment actually received (as-treated)
- Inclusions: All participants with ≥1 dose
- Exclusions: Randomized but never dosed
- Use: Primary population for all safety analyses

**Evaluable Population** (if applicable):
- Definition: Participants with adequate data for specific endpoint assessment
- Inclusions: Participants with valid baseline and post-baseline measurements for specific endpoint
- Use: Sensitivity analysis for specific endpoints

**Primary Population Specification:**
- Primary efficacy analyses: ITT population [or mITT if specified]
- Safety analyses: Safety population
- Supportive efficacy analyses: PP population
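
The populations differ in both who is included and which arm they are analyzed under. A minimal sketch of the assignment rules; the record fields, function name, and sample participants are hypothetical, and the 80% threshold is the example value from the PP definition.

```python
from dataclasses import dataclass
from typing import Optional


@dataclass
class Participant:  # hypothetical record layout
    pid: str
    randomized_arm: str
    received_arm: Optional[str]  # None if never dosed
    dose_fraction: float
    assessments_complete: bool
    major_deviation: bool


def assign_populations(participants, min_dose_fraction=0.80):
    """Map each population to {participant ID: arm analyzed}."""
    pops = {"ITT": {}, "mITT": {}, "PP": {}, "Safety": {}}
    for p in participants:
        pops["ITT"][p.pid] = p.randomized_arm  # everyone randomized, as randomized
        if p.received_arm is None:
            continue  # never dosed: ITT only
        pops["mITT"][p.pid] = p.randomized_arm
        pops["Safety"][p.pid] = p.received_arm  # as treated
        if (p.dose_fraction >= min_dose_fraction
                and p.assessments_complete and not p.major_deviation):
            pops["PP"][p.pid] = p.randomized_arm
    return pops


cohort = [
    Participant("001-001", "Active", "Active", 0.95, True, False),
    Participant("001-002", "Active", None, 0.0, False, False),
    Participant("001-003", "Control", "Active", 1.0, True, True),  # wrong treatment given
]
populations = assign_populations(cohort)
print(populations["Safety"])  # {'001-001': 'Active', '001-003': 'Active'}
```

Participant 001-003 counts as Control in the ITT analysis but as Active in the safety analysis.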

#### 9.4 Statistical Analyses (400 lines):

**CRITICAL: Generate ALL subsections 9.4.1-9.4.9 with detailed methods.**

**9.4.1 General Approach** (30 lines):

**Descriptive Statistics:**
- Categorical: n (%)
- Continuous: mean ± SD, median, range/IQR, min, max

**Inferential Statistics:**
- Alpha: 0.05 (two-sided unless specified)
- 95% confidence intervals for treatment effects
- Missing data per Section 10.4.10

**Statistical Software:** [R/SAS/Stata version X.X]

**Pre-Specified Covariates:** Age, sex, baseline primary endpoint value, stratification factors, [other relevant covariates]

**Assumptions:** Normality (Shapiro-Wilk, Q-Q plots), homogeneity of variance (Levene's), proportional hazards (Schoenfeld residuals). If violated: transformations or nonparametric tests.

**Multiplicity:** Single primary endpoint: no adjustment (for multiple primary endpoints, see Section 9.4.2). Secondary endpoints: [Specify adjustment method or state exploratory]

**9.4.2 Analysis of the Primary Efficacy Endpoint(s)** (50 lines):

**For EACH primary endpoint, generate:**

- **Endpoint:** [Name from Section 3]
- **Definition:** [Full definition]
- **Timing:** [Timepoint]
- **Scale:** [Continuous/Binary/Time-to-event, units]
- **Population:** Intent-to-Treat (ITT) [or mITT]

**Statistical Procedure:**

**If Continuous:**
- ANCOVA: `Y = Treatment + Baseline_Value + Age + Sex + [Stratification_Factors] + Error`
- Least squares means, treatment effect (difference), 95% CI, two-sided p-value, effect size
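
To show what baseline adjustment does, here is a reduced ANCOVA with baseline as the only covariate (age, sex, and stratification factors omitted), solved in closed form with a common slope across arms. The function name and data are hypothetical; the full model would be fitted in the statistical software named in Section 9.4.1.

```python
from math import sqrt
from statistics import mean


def ancova_baseline_only(x_trt, y_trt, x_ctl, y_ctl):
    """Hypothetical helper: returns (adjusted difference, standard error, df)."""
    sxx = sxy = syy = 0.0
    for xs, ys in ((x_trt, y_trt), (x_ctl, y_ctl)):
        mx, my = mean(xs), mean(ys)
        # Pool the within-arm sums of squares and cross-products
        sxx += sum((x - mx) ** 2 for x in xs)
        sxy += sum((x - mx) * (y - my) for x, y in zip(xs, ys))
        syy += sum((y - my) ** 2 for y in ys)
    slope = sxy / sxx
    baseline_gap = mean(x_trt) - mean(x_ctl)
    # Raw difference minus the part explained by baseline imbalance
    difference = mean(y_trt) - mean(y_ctl) - slope * baseline_gap
    df = len(x_trt) + len(x_ctl) - 3  # intercept, treatment, baseline
    mse = (syy - slope * sxy) / df
    se = sqrt(mse * (1 / len(x_trt) + 1 / len(x_ctl) + baseline_gap ** 2 / sxx))
    return difference, se, df


# Illustrative data: the treatment arm starts 2 units higher at baseline
diff, se, df = ancova_baseline_only(
    [12, 14, 16, 18], [11.5, 11.5, 12.5, 14.5],
    [10, 12, 14, 16], [7.5, 7.5, 8.5, 10.5],
)
print(round(diff, 2), round(se, 2), df)  # 3.0 0.49 5
```

The unadjusted difference in this example is 4.0; adjustment removes the 1.0 unit attributable to the baseline gap. The 95% CI uses the t quantile with `df` degrees of freedom.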

**If Binary:**
- Logistic regression: `logit(P[success]) = Intercept + Treatment + [Covariates]`
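- OR with 95% CI and p-value (Wald or likelihood ratio); also report risk difference and relative risk, which are not logistic model coefficients and need their own estimation method [specify]
- Alternative: Chi-square test, or Fisher's exact test if any expected cell count is <5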
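
The three effect measures can be illustrated without covariates from a 2×2 table, using Wald intervals (log scale for OR and RR). This unadjusted sketch stands in for the logistic model, assumes no zero cells, and uses a hypothetical function name and counts.

```python
from math import exp, log, sqrt
from statistics import NormalDist


def two_by_two(success_t, n_t, success_c, n_c, alpha=0.05):
    """Hypothetical helper: unadjusted OR, RR, RD as (estimate, lower, upper)."""
    z = NormalDist().inv_cdf(1 - alpha / 2)
    a, b = success_t, n_t - success_t
    c, d = success_c, n_c - success_c
    p_t, p_c = a / n_t, c / n_c

    def ratio_ci(estimate, se_log):
        return estimate, exp(log(estimate) - z * se_log), exp(log(estimate) + z * se_log)

    rd = p_t - p_c
    se_rd = sqrt(p_t * (1 - p_t) / n_t + p_c * (1 - p_c) / n_c)
    # Smallest expected cell count under independence: min row * min column / total
    min_expected = min(n_t, n_c) * min(a + c, b + d) / (n_t + n_c)
    return {
        "OR": ratio_ci(a * d / (b * c), sqrt(1 / a + 1 / b + 1 / c + 1 / d)),
        "RR": ratio_ci(p_t / p_c, sqrt(1 / a - 1 / n_t + 1 / c - 1 / n_c)),
        "RD": (rd, rd - z * se_rd, rd + z * se_rd),
        "use_fisher": min_expected < 5,
    }


# Assumed counts: 50/100 successes on treatment, 30/100 on control
summary = two_by_two(50, 100, 30, 100)
print([round(v, 2) for v in summary["OR"]])  # [2.33, 1.31, 4.17]
print([round(v, 2) for v in summary["RR"]])  # [1.67, 1.17, 2.38]
```

With common outcomes the OR (2.33) sits well above the RR (1.67), which is why both are worth reporting.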

**If Time-to-Event:**
- Cox regression: `h(t) = h0(t) × exp(Treatment + [Covariates])`
- HR with 95% CI, p-value, Kaplan-Meier curves, log-rank test, median time-to-event
- Check proportional hazards (Schoenfeld residuals)
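
The Kaplan-Meier curve and median time-to-event for one arm can be sketched as below (the Cox model and log-rank test are left to validated software). The function names and data are hypothetical; the median is taken as the first time the estimate falls to 0.5 or below.

```python
from fractions import Fraction


def kaplan_meier(times, events):
    """Hypothetical helper: [(event time, survival)]; events use 1=event, 0=censored."""
    survival, curve = Fraction(1), []
    for t in sorted({t for t, e in zip(times, events) if e}):
        at_risk = sum(1 for u in times if u >= t)  # censored at t still at risk at t
        n_events = sum(1 for u, e in zip(times, events) if u == t and e)
        survival *= Fraction(at_risk - n_events, at_risk)
        curve.append((t, survival))
    return curve


def median_time(curve):
    """First time with survival <= 0.5, or None if the median is not reached."""
    return next((t for t, s in curve if s <= Fraction(1, 2)), None)


# Illustrative follow-up times in months
curve = kaplan_meier([2, 3, 3, 5, 7, 8], [1, 1, 0, 1, 0, 1])
print([(t, round(float(s), 3)) for t, s in curve])
# [(2, 0.833), (3, 0.667), (5, 0.444), (8, 0.0)]
print(median_time(curve))  # 5
```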

**Diagnostics:** Check assumptions, examine residuals, identify outliers

**Presentation:** Table (statistics, effect, CI, p-value), Figure (mean change/proportion/KM curves)

**Sensitivity Analyses:** Per-protocol, complete case, alternative missing data methods, unadjusted

**If Multiple Primary Endpoints:** [Specify multiplicity adjustment method or hierarchical testing order]

**9.4.3 Analysis of the Secondary Endpoint(s)** (40 lines):

**For EACH secondary endpoint (2-5 endpoints):**

**Secondary Endpoint [N]:** [Name]
- Definition: [Full definition]
- Scale: [Continuous/Binary/Time-to-event]
- Population: ITT
- Method: [ANCOVA/Logistic/Cox regression - similar to 10.4.2]
- Treatment effect: [Mean difference/OR/HR with 95% CI], p-value
- Presentation: Table, figure

[Repeat for each secondary endpoint]

**Multiplicity Strategy:** [Hierarchical testing (specify order) OR No adjustment (exploratory) OR Bonferroni/Holm adjustment]
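
Hierarchical (fixed-sequence) testing and the Holm procedure can reach different conclusions from the same p-values. A minimal sketch of both; the function names and p-values are hypothetical.

```python
def fixed_sequence(p_values, alpha=0.05):
    """Test in the pre-specified order at full alpha; stop at the first failure."""
    decisions, still_testing = [], True
    for p in p_values:
        still_testing = still_testing and p < alpha
        decisions.append(still_testing)
    return decisions


def holm_adjust(p_values):
    """Holm step-down adjusted p-values, returned in the original order."""
    m = len(p_values)
    adjusted, running_max = [0.0] * m, 0.0
    for rank, i in enumerate(sorted(range(m), key=lambda j: p_values[j])):
        # The running maximum keeps adjusted p-values monotone
        running_max = max(running_max, min(1.0, (m - rank) * p_values[i]))
        adjusted[i] = running_max
    return adjusted


p_values = [0.01, 0.20, 0.001]  # assumed, listed in hierarchical order
print(fixed_sequence(p_values))                      # [True, False, False]
print([round(p, 3) for p in holm_adjust(p_values)])  # [0.02, 0.2, 0.003]
```

The third endpoint is significant under Holm but cannot be claimed under the hierarchy because the second endpoint failed, so the testing order deserves careful thought.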

**9.4.4 Safety Analyses** (60 lines):

**Analysis Population:** Safety population (all participants with ≥1 dose)

**Adverse Events (AEs):**
- MedDRA Coding: All AEs coded using MedDRA version [X.X] (System Organ Class, Preferred Term)
- Summary tables: Frequency (n) and percentage (%) of participants with:
  - Any AE
  - Treatment-related AEs (Possible, Probable, or Definite relationship)
  - Grade 3-4 AEs (by CTCAE grading)
  - Serious AEs (SAEs)
  - AEs leading to dose reduction
  - AEs leading to treatment discontinuation
  - Fatal AEs (Grade 5)
- AEs by System Organ Class and Preferred Term: Sorted by decreasing frequency
- Denominator: Number of participants in safety population
- Comparison between arms: Descriptive only (no formal statistical testing), but may calculate risk difference if clinically relevant
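
Because the tables report participants rather than events, each participant counts once per Preferred Term. A minimal sketch of that rule; the record layout, function name, and data are hypothetical.

```python
from collections import defaultdict


def ae_incidence(events, safety_n):
    """events: (participant ID, arm, SOC, PT) tuples; safety_n: {arm: denominator}."""
    seen = defaultdict(lambda: defaultdict(set))
    for pid, arm, soc, pt in events:
        seen[(soc, pt)][arm].add(pid)  # a set drops repeat occurrences
    rows = []
    for (soc, pt), by_arm in seen.items():
        cells = {}
        for arm, n in safety_n.items():
            count = len(by_arm.get(arm, ()))
            cells[arm] = (count, round(100 * count / n, 1))
        rows.append((soc, pt, cells))
    # Decreasing total frequency, ties broken alphabetically by PT
    rows.sort(key=lambda row: (-sum(c for c, _ in row[2].values()), row[1]))
    return rows


ae_records = [  # illustrative data
    ("001-001", "Active", "Gastrointestinal disorders", "Nausea"),
    ("001-001", "Active", "Gastrointestinal disorders", "Nausea"),  # repeat episode
    ("001-002", "Active", "Gastrointestinal disorders", "Nausea"),
    ("001-003", "Control", "Gastrointestinal disorders", "Nausea"),
    ("001-003", "Control", "Nervous system disorders", "Headache"),
]
table = ae_incidence(ae_records, {"Active": 40, "Control": 40})
print(table[0][1], table[0][2])  # Nausea {'Active': (2, 5.0), 'Control': (1, 2.5)}
```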

**Serious Adverse Events (SAEs):**
- Separate detailed table for SAEs
- Frequency by SOC and PT
- Relationship to study intervention
- Outcomes: Resolved, ongoing, fatal, resolved with sequelae

**AEs Leading to Discontinuation:**
- Separate table
- By SOC and PT
- Treatment group comparison

**Deaths:**
- Individual participant listings with narratives
- Cause of death
- Relationship to study intervention
- Timing relative to last dose

**Laboratory Data:**
- Shift tables: Baseline CTCAE grade → Worst post-baseline CTCAE grade
  - For key lab parameters: Hemoglobin, ANC, platelets, creatinine, ALT, AST, bilirubin
- Potentially Clinically Significant (PCS) values: Define thresholds for each parameter
  - Example: Hemoglobin <8 g/dL, ANC <1.0 × 10^9/L, ALT >3× ULN
- Frequency of PCS values by treatment group
- Summary statistics: Mean, SD, change from baseline for continuous lab values
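
A shift table for one lab parameter and one arm can be sketched as follows, assuming CTCAE grades are already assigned and each participant has at most one baseline record. The record layout, the "Missing" category, and the data are hypothetical.

```python
from collections import Counter


def shift_table(records):
    """records: (participant ID, is_baseline, CTCAE grade) for one parameter."""
    baseline, worst = {}, {}
    for pid, is_baseline, grade in records:
        if is_baseline:
            baseline[pid] = grade
        else:
            worst[pid] = max(grade, worst.get(pid, grade))  # keep the highest grade
    # Count participants per (baseline grade, worst post-baseline grade) cell
    return Counter(
        (baseline.get(pid, "Missing"), worst.get(pid, "Missing"))
        for pid in baseline.keys() | worst.keys()
    )


alt_records = [  # illustrative ALT grades
    ("001-001", True, 0), ("001-001", False, 1), ("001-001", False, 3),
    ("001-002", True, 0), ("001-002", False, 0),
    ("001-003", True, 1),  # no post-baseline sample
]
shifts = shift_table(alt_records)
print(shifts[(0, 3)], shifts[(0, 0)], shifts[(1, "Missing")])  # 1 1 1
```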

**Vital Signs:**
- Summary statistics at each time point: Mean, SD
- Change from baseline: Mean change, 95% CI
- Outliers: Frequency of values outside normal ranges (e.g., SBP >180 mmHg, HR >120 bpm)

**ECG/Cardiac Assessments (if applicable):**
- QTc interval: Mean, SD, change from baseline, frequency of QTc >480 ms or increase >60 ms
- LVEF: Mean, SD, change from baseline, frequency of LVEF decline >10% or LVEF <50%
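
These thresholds translate directly into flags. The sketch assumes Fridericia's heart-rate correction for QTc (the protocol should name its method) and reads the LVEF decline as absolute percentage points; the function names and values are hypothetical.

```python
def qtcf(qt_ms, heart_rate_bpm):
    """Fridericia correction (assumed method): QT / RR^(1/3), RR in seconds."""
    rr_seconds = 60 / heart_rate_bpm
    return qt_ms / rr_seconds ** (1 / 3)


def cardiac_flags(qtc_baseline, qtc, lvef_baseline, lvef):
    """Hypothetical helper: apply the QTc and LVEF thresholds to one visit."""
    return {
        "QTc >480 ms": qtc > 480,
        "QTc increase >60 ms": qtc - qtc_baseline > 60,
        "LVEF decline >10 points": lvef_baseline - lvef > 10,  # absolute points
        "LVEF <50%": lvef < 50,
    }


print(round(qtcf(400, 75), 1))  # 430.9
flags = cardiac_flags(qtc_baseline=410, qtc=475, lvef_baseline=62, lvef=54)
print([name for name, hit in flags.items() if hit])  # ['QTc increase >60 ms']
```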

**Device-Related Complications (for devices):**
- Device malfunctions: Frequency and type
- Device-related infections
- Need for device removal or revision
- Comparison to predicate device rates (if available)

**9.4.5 Baseline Descriptive Statistics** (30 lines):

**Table 1: Baseline Characteristics by Treatment Arm**

**Purpose:** Describe the treatment groups at baseline so readers can judge their comparability

**Population:** ITT population

**Variables included:**
- Demographics:
  - Age: Mean ± SD, median, range
  - Sex: n (%) Male, Female
  - Race: n (%) for each category (White, Black/African American, Asian, Other)
  - Ethnicity: n (%) Hispanic/Latino, Not Hispanic/Latino
- Disease Characteristics:
  - Disease duration: Mean ± SD, median
  - Disease stage/severity: n (%) for each category
  - Baseline primary endpoint value: Mean ± SD, median
- Prior Treatments:
  - Prior [specific treatment 1]: n (%)
  - Prior [specific treatment 2]: n (%)
  - Number of prior treatments: Mean ± SD, median
- Baseline Efficacy Measures:
  - Baseline values for primary and key secondary endpoints: Mean ± SD for continuous, n (%) for categorical
- Baseline Laboratory Values:
  - Key lab parameters: Mean ± SD

**Presentation:**
- Three columns: Intervention Arm, Control Arm, Total
- Continuous variables: Mean ± SD, median (range)
- Categorical variables: n (%)
- **NO statistical testing between arms**: Baseline comparisons are descriptive only; no p-values presented
- Rationale: Randomization ensures balance; hypothesis testing at baseline is inappropriate
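
One row of the three-column layout can be sketched as follows, with no p-value column. The helper names, formatting, and data are assumptions, and missing values are not handled.

```python
from collections import Counter
from statistics import mean, median, stdev


def summarize_continuous(values):
    """Mean +/- sample SD, median (range)."""
    return (f"{mean(values):.1f} +/- {stdev(values):.1f}, "
            f"{median(values):.1f} ({min(values)}-{max(values)})")


def summarize_categorical(values):
    """n (%) per category, with the column total as denominator."""
    counts = Counter(values)
    return {k: f"{n} ({100 * n / len(values):.1f}%)" for k, n in sorted(counts.items())}


def baseline_row(intervention, control, summarize):
    """Hypothetical helper: the Total column pools raw values, not arm summaries."""
    return {
        "Intervention": summarize(intervention),
        "Control": summarize(control),
        "Total": summarize(intervention + control),
    }


age = baseline_row([50, 60, 70], [55, 65, 75], summarize_continuous)  # illustrative
print(age["Total"])  # 62.5 +/- 9.4, 62.5 (50-75)
```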

**9.4.6 Planned Interim Analyses** (40 lines):

**If Interim Analyses Planned:**

**Purpose:** [Efficacy/futility/safety monitoring]
**Timing:** [X% enrollment/X months/X events]
**Number:** [1, 2, or more]
**DSMB:** Conducts analyses; investigators/sponsor blinded; recommends continue/modify/terminate

**Methods:**

**Efficacy:** Group sequential design, O'Brien-Fleming or Lan-DeMets alpha spending, overall alpha = 0.05 maintained
**Futility:** Conditional power approach; stop if < [threshold, e.g., 20%]
**Safety:** DSMB reviews unblinded data; no formal boundary
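
Conditional power depends on what is assumed about the data still to come. A minimal sketch using the B-value formulation, comparing the current trend with the design alternative. The function name, the interim Z of 1.0, and the fixed-design final critical value (which ignores later interim looks) are assumptions.

```python
from math import sqrt
from statistics import NormalDist

Z = NormalDist()


def conditional_power(z_interim, info_fraction, drift=None, z_final=None):
    """Hypothetical helper: P(final Z > z_final | interim data).

    drift is the expected final Z under the assumed effect; None uses the current trend.
    """
    t = info_fraction
    b_value = z_interim * sqrt(t)
    if drift is None:
        drift = b_value / t  # current-trend estimate
    if z_final is None:
        z_final = Z.inv_cdf(0.975)  # assumed fixed-design critical value
    expected_final = b_value + drift * (1 - t)
    return 1 - Z.cdf((z_final - expected_final) / sqrt(1 - t))


# Design drift for two-sided alpha 0.05 and 80% power
design_drift = Z.inv_cdf(0.975) + Z.inv_cdf(0.80)
print(round(conditional_power(1.0, 0.5), 2))                      # 0.22
print(round(conditional_power(1.0, 0.5, drift=design_drift), 2))  # 0.58
```

The gap between 0.22 and 0.58 shows why the protocol should state which assumption the futility threshold refers to.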

**Interim Analysis Plan:**

| Analysis | Timing | Info Fraction | Efficacy Boundary | Futility Boundary | Alpha Spent |
|----------|--------|---------------|-------------------|-------------------|-------------|
| Interim 1 | 50% | 0.50 | 3.47 (p=0.001) | <20% | 0.001 |
| Interim 2 | 75% | 0.75 | 2.51 (p=0.012) | <30% | 0.011 |
| Final | 100% | 1.00 | 2.00 (p=0.045) | N/A | 0.045 |
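
Boundaries depend on the spending function and the information fractions, so they should be computed for each design rather than copied. The sketch assumes symmetric two-sided boundaries, Lan-DeMets O'Brien-Fleming-type spending with alpha/2 per side, and non-binding futility, and it integrates numerically on a simple grid. The function names are hypothetical; final values belong to validated group sequential software.

```python
from math import exp, pi, sqrt
from statistics import NormalDist

PHI = NormalDist()


def obf_spending(t, alpha=0.05):
    """Cumulative two-sided alpha spent at information fraction t."""
    return 4 * (1 - PHI.cdf(PHI.inv_cdf(1 - alpha / 4) / sqrt(t)))


def efficacy_boundaries(fractions, alpha=0.05, steps=400):
    """Hypothetical helper: critical Z at each look under the null hypothesis."""
    # Distribution of B(t) = Z * sqrt(t) among trials still running; starts at 0
    points, mass = [0.0], [1.0]
    t_prev, spent_prev, result = 0.0, 0.0, []
    for t in fractions:
        sd = sqrt(t - t_prev)  # SD of the independent increment since the last look
        spent = obf_spending(t, alpha)

        def crossing(c):
            bound = c * sqrt(t)
            return sum(m * (PHI.cdf((-bound - s) / sd) + PHI.cdf((s - bound) / sd))
                       for s, m in zip(points, mass))

        # Bisection: match the crossing probability to the newly spent alpha
        lo, hi = 0.0, 10.0
        for _ in range(50):
            mid = (lo + hi) / 2
            if crossing(mid) > spent - spent_prev:
                lo = mid
            else:
                hi = mid
        result.append(hi)

        # Carry the non-crossing mass forward on a midpoint grid
        b = hi * sqrt(t)
        h = 2 * b / steps
        grid = [-b + (i + 0.5) * h for i in range(steps)]
        scale = h / (sd * sqrt(2 * pi))
        mass = [scale * sum(m * exp(-((g - s) / sd) ** 2 / 2) for s, m in zip(points, mass))
                for g in grid]
        points, t_prev, spent_prev = grid, t, spent
    return result


looks = [0.50, 0.75, 1.00]
print([round(c, 2) for c in efficacy_boundaries(looks)])  # [2.96, 2.36, 2.01]
print([round(obf_spending(t), 4) for t in looks])         # [0.0031, 0.0193, 0.05]
```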

**Impact:** CIs and p-values adjusted for multiple looks; estimates adjusted for early stopping bias if applicable

**Reporting:** If early stop, report reason, results, analyses conducted

---

**If NO Interim Analyses:**
- No formal efficacy/futility analyses; study continues to full enrollment unless safety concerns
- **Safety Monitoring:** Investigators (continuous); DSMB/SMC reviews aggregate data [frequency]; DSMB may recommend termination; operates under charter (Section 10.6)

**9.4.7 Sub-Group Analyses** (50 lines):

**Purpose:** Explore consistency of treatment effect across participant subgroups (hypothesis-generating, not confirmatory)

**Pre-Specified Subgroups:**
1. Age: <65 years vs ≥65 years
2. Sex: Male vs Female
3. Race/Ethnicity: [Specify categories based on enrollment, e.g., White vs Non-White]
4. Baseline disease severity: [Define categories, e.g., Mild vs Moderate/Severe]
5. Disease-specific subgroups:
   - [e.g., Biomarker status: Positive vs Negative]
   - [e.g., Disease stage: Early vs Advanced]
   - [e.g., Prior treatment: Yes vs No]
6. [Additional pre-specified subgroups relevant to intervention and indication]

**Analysis Method:**

**Interaction Tests:**
- Test for subgroup × treatment interaction in regression model
- Model: Outcome = Treatment + Subgroup + Treatment×Subgroup + [Covariates]
- P-value for interaction term indicates whether treatment effect differs between subgroups
- Significance level: P < 0.10 considered suggestive of interaction (more lenient than 0.05 due to low power)
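
For a two-level subgroup, the interaction test can be approximated by a z-test on the difference between the two subgroup estimates. This is a simpler stand-in for the regression interaction term, not the model itself; the function name and estimates are hypothetical, and OR or HR estimates must be passed on the log scale.

```python
from math import sqrt
from statistics import NormalDist


def interaction_p(estimate_1, se_1, estimate_2, se_2):
    """Hypothetical helper: two-sided p-value for a difference in subgroup effects."""
    # Subgroups contain different participants, so their variances add
    z = (estimate_1 - estimate_2) / sqrt(se_1 ** 2 + se_2 ** 2)
    return 2 * (1 - NormalDist().cdf(abs(z)))


# Assumed mean differences: -5 (SE 2) for age <65, -1 (SE 2) for age >=65
p = interaction_p(-5, 2, -1, 2)
print(round(p, 3), p < 0.10)  # 0.157 False
```

Here one subgroup is significant on its own (z = -2.5) and the other is not (z = -0.5), yet the interaction test gives no evidence that the effects differ.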

**Forest Plots:**
- Treatment effect estimate (mean difference, OR, or HR) with 95% CI for each subgroup
- Overall treatment effect for comparison
- Visual assessment of consistency

**Interpretation:**
- Subgroup analyses are exploratory and hypothesis-generating
- Not adjusted for multiplicity (multiple subgroups tested)
- Interpret with caution: Risk of false positives
- Consistency assessment: Determine if treatment effect is generally consistent across subgroups
- If interaction p < 0.10: Describe difference and note exploratory nature

**Reporting:**
- Subgroup analyses reported in exploratory analyses section
- Clearly labeled as exploratory
- Limitations acknowledged

**9.4.8 Tabulation of Individual Participant Data** (20 lines):

**All individual participant data will be presented as participant-level listings in appendices, separate from the summary tables.**

**Listings Include:**
1. Demographics: Individual participant demographics (ID, age, sex, race, ethnicity, study arm)
2. Adverse Event Listings:
   - All AEs: Every AE for every participant (ID, AE term, start/stop date, severity, relationship, outcome)
   - SAEs: Separate listing for serious AEs
   - AEs Leading to Discontinuation: Separate listing
   - Deaths: Separate listing with narratives
3. Concomitant Medications: All medications taken during study (ID, medication name, dose, route, start/stop date, indication)
4. Laboratory Data: All lab values at all time points (ID, parameter, value, unit, date, normal range, CTCAE grade)
5. Efficacy Endpoints: Individual endpoint values at all time points (ID, endpoint, value, date)
6. Protocol Deviations: All deviations (ID, deviation description, date, impact)

**Sorting:** Listings sorted by treatment group, then subject ID, then visit or date

**Purpose:**
- Support summary tables and analyses
- Available for regulatory inspection
- Enable identification of individual participant patterns

**9.4.9 Exploratory Analyses** (40 lines):

**Purpose:** Generate hypotheses for future studies; not powered or adjusted for multiplicity

**Exploratory Analyses Include:**

1. **Exploratory Endpoints** (from Section 4):
   - [List specific exploratory endpoints]
   - Descriptive statistics and treatment comparisons
   - No formal hypothesis testing

2. **Correlation Analyses:**
   - Correlation between biomarkers and efficacy endpoints
   - Example: "Assess correlation between [biomarker X] levels and primary endpoint response"
   - Methods: Pearson or Spearman correlation, scatter plots

3. **Post-Hoc Subgroup Analyses:**
   - Subgroups not pre-specified in Section 10.4.7
   - Generated based on emerging data patterns
   - Clearly labeled as post-hoc

4. **Responder Analyses:**
   - Define responder criteria: [e.g., "Participants achieving ≥50% improvement in primary endpoint"]
   - Proportion of responders in each treatment arm
   - Characteristics of responders vs non-responders

5. **Dose-Response Analyses (if multiple dose levels):**
   - Assess relationship between dose and efficacy
   - Assess relationship between dose and safety

6. **Longitudinal Analyses:**
   - Trajectory of endpoints over time
   - Mixed models for repeated measures
   - Growth curve analyses
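
The responder definition in item 4 leaves two choices open: the direction of improvement and the handling of missing follow-up. A minimal sketch assuming a lower score is better, baseline values are positive, and missing follow-up counts as non-response; the function name and data are hypothetical.

```python
def responder_rate(pairs, threshold=0.50):
    """pairs: (baseline, follow-up or None). Returns (responders, proportion)."""
    responders = sum(
        1 for baseline, follow_up in pairs
        # Assumptions: lower is better; missing follow-up is a non-response
        if follow_up is not None and (baseline - follow_up) / baseline >= threshold
    )
    return responders, responders / len(pairs)


arm_scores = [(20, 8), (30, 20), (10, 5), (25, None)]  # illustrative data
print(responder_rate(arm_scores))  # (2, 0.5)
```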

**Methods:**
- Descriptive statistics predominant
- Exploratory modeling
- Graphical displays

**Multiplicity:**
- No adjustment for multiplicity
- Purely hypothesis-generating

**Interpretation:**
- Results interpreted with caution
- Acknowledge exploratory nature and risk of false positives
- Use to inform future research questions

**9.4.10 Missing Data Handling** (30 lines):

**Primary Approach** (choose based on endpoint/design):

- **MMRM (Mixed Model for Repeated Measures):** For continuous endpoints with multiple timepoints; uses all observed data without explicit imputation; assumes missing at random (MAR)
- **Multiple Imputation:** MICE or similar; 20-50 imputations; combined via Rubin's rules; assumes MAR
- **LOCF (Last Observation Carried Forward):** Generally NOT recommended unless it is the field standard; assumes no change after dropout

**Rationale:** [Justify method based on expected patterns and literature]
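
The pooling step of multiple imputation (Rubin's rules) can be sketched as follows. The function name and inputs are hypothetical, only three imputations are shown for brevity, and the degrees of freedom use Rubin's large-sample formula without a small-sample correction.

```python
from statistics import mean, variance


def rubin_pool(estimates, variances):
    """Hypothetical helper: returns (pooled estimate, total variance, df)."""
    m = len(estimates)
    within = mean(variances)        # average squared standard error
    between = variance(estimates)   # sample variance across imputations
    inflated = (1 + 1 / m) * between
    total = within + inflated
    df = float("inf") if inflated == 0 else (m - 1) * (1 + within / inflated) ** 2
    return mean(estimates), total, df


# Assumed treatment effects and squared SEs from three imputed datasets
estimate, total_var, df = rubin_pool([2.0, 2.5, 3.0], [0.5, 0.5, 0.5])
print(estimate, round(total_var, 3), round(df, 1))  # 2.5 0.833 12.5
```

The total variance exceeds the average within-imputation variance (0.5) because it also carries the uncertainty about the missing values.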

**Sensitivity Analyses:**

1. **Complete Case:** Observed outcomes only (MCAR assumption)
2. **Worst-Case:** Intervention = worst, Control = best (conservative)
3. **Best-Case:** Intervention = best, Control = worst (optimistic)
4. **Tipping Point:** Identify assumptions that would change conclusions
5. **Pattern-Mixture:** Model outcomes by missingness pattern (if potentially informative)
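
For a binary endpoint, a simple tipping-point analysis enumerates every way the missing outcomes could resolve; the worst-case and best-case analyses are the two corners of that grid. The sketch assumes an unadjusted pooled z-test; the function names and counts are hypothetical.

```python
from math import sqrt
from statistics import NormalDist


def favors_treatment(s_t, n_t, s_c, n_c, alpha=0.05):
    """Pooled two-proportion z-test (assumed), significant in favor of treatment."""
    pooled = (s_t + s_c) / (n_t + n_c)
    se = sqrt(pooled * (1 - pooled) * (1 / n_t + 1 / n_c))
    z = (s_t / n_t - s_c / n_c) / se
    return z > NormalDist().inv_cdf(1 - alpha / 2)


def tipping_points(s_t, n_t, miss_t, s_c, n_c, miss_c):
    """For each count of missing treatment participants imputed as successes, return
    the fewest imputed control successes that remove significance (None if never)."""
    return {
        k_t: next((k_c for k_c in range(miss_c + 1)
                   if not favors_treatment(s_t + k_t, n_t, s_c + k_c, n_c)), None)
        for k_t in range(miss_t + 1)
    }


# Assumed: 100 randomized per arm, 10 missing per arm, 50 vs 30 observed successes
grid = tipping_points(50, 100, 10, 30, 100, 10)
print(grid[0], grid[10])  # 7 None
```

In this example, if none of the missing treatment participants succeeded, the result holds until 7 of the 10 missing control participants are counted as successes. The report should discuss whether that scenario is clinically plausible.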

**Missing Covariates:** Complete case (if few) OR multiple imputation

**Dropouts:** Compare time to discontinuation (KM, log-rank), tabulate reasons, assess if differential dropout suggests informative missingness

**Reporting:** Describe patterns, report n (%) missing, reasons by arm, sensitivity results, impact on conclusions

---

### Section 10: SUPPORTING DOCUMENTATION AND OPERATIONAL CONSIDERATIONS (400 lines)

#### 10.1 Informed Consent Process (50 lines):

**Documents:** ICF for adults; assent for minors (if <18 years); optional consents (future specimen/data use, genetic research)

**Procedures:**
- **Who:** PI or qualified trained designee
- **When:** Before study-specific procedures; adequate time to review
- **Language:** Participant's native language; 8th grade reading level; avoid jargon
- **Process:** Verbal explanation, written ICF, time to review (≥24 hrs if possible), questions answered, emphasize voluntary participation and withdrawal rights

**Key Elements (21 CFR 50.25):** Research purpose, duration, procedures, experimental nature, risks/discomforts, benefits, alternatives, confidentiality, compensation (if applicable), voluntary participation, withdrawal rights, contact information

**Documentation:** Signed/dated by participant (or LAR) and person obtaining consent; original in study records, copy to participant, documented in medical record

**Re-Consent:** If protocol amended with new risks, re-consent required; amended ICF submitted to IRB; currently enrolled and new participants sign updated form

**Compliance:** 21 CFR Part 50, ICH-GCP E6(R2), IRB requirements, HIPAA Authorization (US studies)

#### 10.2 Study Discontinuation and Closure (50 lines):

**Circumstances for Early Study Termination:**
1. Unacceptable safety profile: SAE rate or severity exceeds acceptable risk
2. Futility: Interim analysis demonstrates low probability of achieving study objectives
3. External data: New data from other studies renders study obsolete or unethical
4. Regulatory authority decision: FDA or other regulatory body requests study termination
5. Sponsor decision: Business, financial, or strategic reasons
6. Inadequate enrollment: Unable to enroll sufficient participants within reasonable timeframe

**Procedures Upon Early Termination:**

**Notification:**
- Notify FDA (for IND/IDE studies): Within required timeframe per regulations
- Notify IRB: Immediately, with reason for termination
- Notify participants: Letter sent to all enrolled participants explaining termination
- Notify investigators: All sites notified
- Update ClinicalTrials.gov: Update study status to "Terminated" with reason

**Safety Follow-Up:**
- Enrolled participants: Continue safety follow-up per protocol or abbreviated schedule
- Ongoing AE monitoring: AEs followed to resolution or stabilization
- Final safety assessment: Encourage participants to complete final safety visit

**Data Collection:**
- Collect all data up to termination point
- Complete data entry for available data
- Perform final database lock

**Analysis and Reporting:**
- Analyze all available data
- Final study report prepared
- Report submitted to FDA and IRB
- Results posted on ClinicalTrials.gov (per 42 CFR Part 11 if applicable)

**Study Closure (Planned Completion):**
- Last participant completes last visit
- All data collected and entered
- All queries resolved
- Database locked
- Statistical analysis performed
- Final study report prepared
- Close-out visits at all sites
- Study records archived

#### 10.3 Confidentiality and Privacy (40 lines):

**HIPAA Compliance (if US study):**
- Participants sign HIPAA Authorization for use and disclosure of Protected Health Information (PHI)
- Authorization covers: Use of PHI for research, disclosure to sponsor, disclosure to regulatory authorities, disclosure for safety reporting
- Authorization specifies: Types of PHI to be used, who may use/disclose PHI, purpose, expiration (or statement that no expiration), right to revoke

**Data Protection:**
- Deidentified data: Participants assigned unique subject identification numbers (e.g., "001-001")
- No personal identifiers in study database: No names, addresses, dates of birth (only age), medical record numbers
- Secure data storage: Electronic data stored on password-protected, encrypted servers
- Physical records: Kept in locked filing cabinets in secure area
- Limited access: Only authorized study personnel have access to identifiable data
- Site master log: Links subject ID to identifiable information; kept separately in locked location

**Data Transfer:**
- Data transmitted to sponsor via secure encrypted transmission
- No PHI included in routine data transmissions
- Identifiable data (e.g., for SAE reporting) sent via secure methods

**GDPR Compliance (if EU participants or sites):**
- Data processing per General Data Protection Regulation (GDPR) requirements
- Data Processing Agreement between sponsor and sites
- Participant rights: Access to data, rectification, erasure (right to be forgotten), data portability, restriction of processing
- Legal basis for processing: Participant consent, legal obligations (regulatory requirements)
- Data retention: Specify retention period (per ICH-GCP: minimum 2 years after last approval or longer per regulations)
- Data Protection Officer: Appointed if required

**Confidentiality Breach:**
- Report to sponsor, IRB, and participants (if identifiable)
- Mitigation measures implemented
- Report to relevant authorities (OCR for HIPAA, supervisory authority for GDPR)

#### 10.4 Future Use of Stored Specimens and Data (30 lines):

**Optional Consent for Future Research:**
- Separate section in ICF or separate consent form
- Participants may consent to study but decline future use
- Voluntary: No impact on study participation if declined

**Future Research Uses:**
- Biospecimens (blood, tissue, other samples) may be stored for future research
- Types of future research: Unspecified at this time; may include genetic/genomic research, biomarker discovery, other exploratory research
- Identifiability: Specimens coded or deidentified
- Sharing: Specimens may be shared with other researchers (academic, commercial)
- Commercial use: Potential for commercial use; no financial benefit to participant
- Results: Future research results not returned to participants (unless clinically actionable and IRB approved)

**Storage:**
- Duration: Specify (e.g., "Specimens stored for up to 15 years" or "indefinitely")
- Location: Biorepository or sponsor facility
- Destruction: Participant may request specimen destruction at any time

**Re-Contact:**
- Participant may be re-contacted for additional studies if consented
- Contact information kept separately from specimens

**Withdrawal:**
- Participant may withdraw consent for future use at any time
- Specimens destroyed upon request
- Data already generated from specimens may be retained

#### 10.5 Key Roles and Study Governance (40 lines):

**Sponsor:** Overall oversight; regulatory submissions (IND/IDE, safety/annual reports, amendments); funding; monitoring/QA; data management (eCRF, database); safety reporting; study supplies; site support; closeout (final report, results posting, archiving)

**Principal Investigator (PI):** Conduct study per protocol; regulatory compliance (21 CFR 50, 56, 312/812, ICH-GCP); IRB submissions/approvals; informed consent; participant safety/AE management; SAE reporting (sponsor within 24 hrs, IRB per timeline); data accuracy; staff supervision/training; study supplies accountability; available for FDA inspections; protocol deviation reporting

**Medical Monitor (if applicable):** Safety oversight; SAE review/causality; dosing decisions; stopping rule evaluation (if no DSMB); protocol questions; emergency unblinding authority; safety report assistance

**Biostatistician:** Write SAP; review/validate sample size; generate randomization schedule; perform analyses; interim analyses (if planned); prepare statistical sections; support regulatory submissions

**Steering Committee (if applicable):** Protocol design/amendments; study oversight; publication/authorship decisions; members: PI, sponsor, KOLs, biostatistician

**DSMB:** See Section 10.6

#### 10.6 Safety Oversight (50 lines):

**For DEVICES (21 CFR 812):**

**IDE Classification:**
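- **Significant Risk (SR):** Presents a potential for serious risk to participants, including implants, life-supporting or life-sustaining devices, and devices of substantial diagnostic/therapeutic importance → Full IDE (FDA and IRB approval, investigational labeling, annual FDA reports, safety reports)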
- **Non-Significant Risk (NSR):** Doesn't meet SR criteria → Abbreviated IDE (IRB approval only, FDA may audit)

**Approval Process:**
- SR: IDE to FDA (30-day review) → IRB approval → Study begins
- NSR: IRB approval with NSR determination → Study begins

**Device Classification:** Class III (usually SR, requires PMA); Class II (SR or NSR); Class I (usually exempt unless SR)

**Predicate Safety (510(k) pathway):** Leverage predicate device safety data, justify similar profile

---

**For DRUGS (21 CFR 312):**

**IND Requirements:**
- Phase [2 or 3]; IND submission to FDA (30-day review, may proceed if no hold)
- IRB approval, informed consent (21 CFR 50)
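- Safety reporting (21 CFR 312.32): 15 calendar days (serious and unexpected suspected adverse reactions); 7 calendar days (unexpected fatal or life-threatening suspected adverse reactions)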
- Annual reports: Safety, progress, amendments, IB updates
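
The two expedited timelines start from different events under 21 CFR 312.32: 7 calendar days from the sponsor's initial receipt of the information, and 15 calendar days from the sponsor's determination that it qualifies for reporting. A minimal sketch for individual case reports only (other reporting triggers are omitted); the function name and dates are hypothetical.

```python
from datetime import date, timedelta


def ind_safety_deadlines(serious, unexpected, suspected_reaction,
                         fatal_or_life_threatening, received, qualified):
    """Hypothetical helper: expedited deadlines for one individual case."""
    if not (serious and unexpected and suspected_reaction):
        return {}  # not expedited on an individual-case basis
    deadlines = {"15-day report": qualified + timedelta(days=15)}
    if fatal_or_life_threatening:
        # The 7-day notification is in addition to the 15-day report
        deadlines["7-day notification"] = received + timedelta(days=7)
    return deadlines


# Assumed dates for a life-threatening, unexpected suspected adverse reaction
due = ind_safety_deadlines(True, True, True, True, date(2025, 3, 1), date(2025, 3, 3))
print(due["7-day notification"], due["15-day report"])  # 2025-03-08 2025-03-18
```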

---

**For ALL STUDIES:**

**DSMB/SMC:**

**When Required:** High-risk (mortality/morbidity endpoints), serious toxicities, vulnerable populations, blinded trials with interim analyses, large multi-site, NIH-funded (risk-based)

**When Not Required:** Low-risk, short duration, small studies with internal monitoring

**DSMB Structure:** 3-7 independent experts (clinical, biostatistician, ethicist); operates under formal charter

**Meetings:** [Quarterly/semi-annually/annually]; closed sessions (unblinded data), open sessions (blinded data)

**Responsibilities:** Review unblinded safety/efficacy, assess benefit-risk, evaluate stopping rules, recommend continue/modify/terminate

**If No DSMB:** Internal monitoring by medical monitor/sponsor; periodic safety review; IRB reviews at continuing review

**Stopping Rules:**
- **Safety:** Excess SAEs ([threshold-fold increase]), specific Grade 4 toxicities (>[X]%), deaths exceed threshold
- **Futility:** Conditional power <20% (Section 10.4.6)
- **Efficacy:** Crosses pre-specified boundary (Section 10.4.6)

#### 10.7 Clinical Monitoring (40 lines):

**Monitoring Plan:**
- Monitoring approach: On-site monitoring and/or central monitoring
- Risk-based approach: Monitoring intensity based on risk level per FDA guidance "Oversight of Clinical Investigations — A Risk-Based Approach to Monitoring"

**Monitoring Frequency:**
- Site initiation visit: Before first participant enrolled
- Periodic monitoring visits: Frequency based on risk and enrollment rate
  - High-risk: Monthly or quarterly
  - Moderate-risk: Quarterly or semi-annually
  - Low-risk: Semi-annually or annually
- Close-out visit: After last participant completes study

**Monitoring Activities:**
- Regulatory document review: IRB approval, ICFs, CV of PI, training documentation, delegation log
- Informed consent verification: Review process, verify signed consents for sample of participants
- Source data verification (SDV): Compare eCRF data to source documents for accuracy
  - 100% SDV for key data points (primary endpoint, SAEs, eligibility, informed consent)
  - Targeted SDV for other data points (sample of participants)
- Inclusion/exclusion criteria verification: Confirm eligibility for sample of participants
- AE reporting verification: Confirm SAEs reported to sponsor and IRB within required timeframes
- Study intervention accountability: Verify drug/device accountability records
- Protocol compliance: Identify protocol deviations
- Data quality: Review data completeness and quality

**Monitoring Reports:**
- Monitor prepares monitoring visit report after each visit
- Report submitted to sponsor
- Site receives findings and responds to any issues
- Follow-up on corrective actions

**Central Monitoring:**
- Remote data review: Real-time review of eCRF data for quality, consistency, and patterns
- Statistical methods: Detect outliers, unusual patterns, potential fraud
- Risk-based: Focus on key data points
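
One simple screening method for site-level outliers is the modified z-score based on the median absolute deviation (MAD). The method, the 3.5 cutoff, the function name, and the data are assumptions, and the sketch ignores differences in site size.

```python
from statistics import median


def flag_outlier_sites(metric_by_site, cutoff=3.5):
    """Hypothetical helper: sites whose modified z-score exceeds the assumed cutoff."""
    center = median(metric_by_site.values())
    mad = median(abs(v - center) for v in metric_by_site.values())
    if mad == 0:
        return []  # no spread to scale by; another method is needed
    # 0.6745 makes the score comparable to a standard z-score for normal data
    return [site for site, v in metric_by_site.items()
            if abs(0.6745 * (v - center) / mad) > cutoff]


# Illustrative AEs reported per participant at each site
ae_rates = {"001": 1.9, "002": 2.1, "003": 2.0, "004": 2.2, "005": 0.3}
print(flag_outlier_sites(ae_rates))  # ['005']
```

A flag is a prompt for follow-up (here, possible AE under-reporting at site 005), not a finding in itself.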

#### 10.8 Quality Assurance and Quality Control (40 lines):

**Quality Assurance (QA) Procedures:**

**Standard Operating Procedures (SOPs):**
- Sponsor SOPs: Cover all aspects of study conduct (monitoring, data management, safety reporting, etc.)
- Site SOPs: Cover site-specific procedures (informed consent, AE reporting, lab processing, etc.)
- Training on SOPs required

**Training:**
- Investigator meeting: All investigators and coordinators attend site initiation meeting
- Protocol training: Detailed training on protocol procedures, eligibility, endpoints, safety
- eCRF training: Training on electronic data capture system
- GCP training: ICH-GCP training required for all study staff
- Device/intervention training: Training on intervention administration (especially for devices)

**Audits:**
- Sponsor audits: Periodic audits of sites by sponsor QA department
- Regulatory inspections: FDA inspections (for cause or routine)
- Audit preparedness: Sites maintain inspection-ready study files

**Quality Control (QC) Procedures:**

**Data Quality:**
- Edit checks: Automated range checks, consistency checks, logic checks in eCRF
- Query management: System generates queries for out-of-range or inconsistent data
- Query resolution: Site responds to queries, provides corrections or explanations
- Data review: Regular data review meetings
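
The three kinds of edit check can be sketched as rules that each emit a query. The field names, ranges, and messages are hypothetical; actual checks are configured in the EDC system.

```python
from datetime import date

RANGES = {"sbp_mmhg": (70, 220), "heart_rate_bpm": (35, 180)}  # assumed limits


def edit_checks(record):
    """Hypothetical helper: return the queries raised by one eCRF record."""
    queries = []
    # Range checks (also catch missing required values)
    for field, (low, high) in RANGES.items():
        value = record.get(field)
        if value is None:
            queries.append(f"{field}: missing")
        elif not low <= value <= high:
            queries.append(f"{field}: {value} outside {low}-{high}")
    # Consistency check across dates
    if record["visit_date"] < record["consent_date"]:
        queries.append("visit_date precedes consent_date")
    # Logic check: a resolved AE needs a stop date
    if record.get("ae_outcome") == "Resolved" and record.get("ae_stop_date") is None:
        queries.append("resolved AE lacks ae_stop_date")
    return queries


visit = {"sbp_mmhg": 250, "heart_rate_bpm": 72, "ae_outcome": "Resolved",
         "consent_date": date(2025, 1, 10), "visit_date": date(2025, 1, 20)}
print(edit_checks(visit))
# ['sbp_mmhg: 250 outside 70-220', 'resolved AE lacks ae_stop_date']
```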

**Protocol Compliance:**
- Protocol deviation tracking: All deviations documented and tracked
- Corrective and preventive actions (CAPA): Implement CAPA for recurring deviations

**Quality Metrics:**
- Define quality metrics: Query rates, deviation rates, enrollment rates, monitoring findings
- Track metrics over time
- Review at study team meetings
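
Each metric needs an explicit denominator before it can be compared across sites or over time. The sketch below shows one possible set of definitions; the denominators, names, and counts are assumptions for illustration.

```python
def quality_metrics(queries, fields_entered, deviations, enrolled, planned_to_date):
    """Compute hypothetical site-level quality metrics for one review period."""

    def ratio(numerator, denominator):
        # Report None rather than dividing by zero for sites with no data yet.
        return None if denominator == 0 else numerator / denominator

    return {
        "queries_per_100_fields": ratio(100 * queries, fields_entered),
        "deviations_per_participant": ratio(deviations, enrolled),
        "enrollment_vs_plan": ratio(enrolled, planned_to_date),
    }


metrics = quality_metrics(45, 1500, 6, 24, 30)
print(metrics)
# {'queries_per_100_fields': 3.0, 'deviations_per_participant': 0.25, 'enrollment_vs_plan': 0.8}
```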

**Oversight:**
- Sponsor quality management
- Regular study team meetings to review quality

#### 10.9 Data Handling and Record Keeping (60 lines):

**Data Collection and Management:**

**Electronic Data Capture (EDC):**
- eCRF system: [Specify system name, e.g., "Medidata Rave", "REDCap", or state "TBD"]
- Web-based access: Sites access eCRF via secure web browser
- User access: Role-based access control; unique usernames and passwords
- Training: Sites trained on eCRF before use

**CRF Completion:**
- Timeliness: Data entered within [X] days of visit (e.g., 3-5 business days)
- Accuracy: Data transcribed from source documents accurately
- Completeness: All required fields completed
- Queries: Respond to data queries within [X] days (e.g., 5 business days)
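
Because the example windows are in business days, a due date is not a simple date offset. A minimal sketch, assuming a Monday to Friday work week, counting that starts the day after the visit or query, and an optional site holiday list (the function name is hypothetical):

```python
from datetime import date, timedelta


def add_business_days(start, days, holidays=frozenset()):
    """Return the date `days` business days after `start` (hypothetical helper)."""
    current = start
    while days > 0:
        current += timedelta(days=1)
        # weekday() is 0-4 for Monday-Friday; skip weekends and listed holidays.
        if current.weekday() < 5 and current not in holidays:
            days -= 1
    return current


# A Wednesday visit with a 5-business-day entry window.
print(add_business_days(date(2025, 12, 3), 5))  # 2025-12-10
```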

**Query Resolution:**
- System generates automated queries for missing or inconsistent data
- Monitor generates manual queries during monitoring visits
- Site responds: Correct data or provide explanation
- Query closure: Monitor or data manager closes query after review

**Data Quality Checks:**
- Real-time edit checks during data entry
- Batch edit checks run periodically
- Medical review: Medical monitor reviews safety data
- Statistical review: Biostatistician reviews data for patterns and outliers

**Data Management:**
- Database design: Sponsor data management team designs database
- Database testing: User acceptance testing before go-live
- Data cleaning: Iterative process that continues until the database is clean
- Database lock: Database locked for analysis after all queries are resolved and monitoring is complete
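
The query lifecycle and the lock condition can be modeled as a small state machine. The state and action names are hypothetical, and the "reissue" path (a reviewer rejecting the site's answer) is an assumption added to show why cleaning is iterative.

```python
# (current state, action) -> next state. Names are hypothetical.
TRANSITIONS = {
    ("open", "respond"): "answered",    # Site corrects data or explains.
    ("answered", "close"): "closed",    # Monitor or data manager accepts.
    ("answered", "reissue"): "open",    # Assumed path: answer not accepted.
}


def advance(state, action):
    """Return the next query state, rejecting transitions not listed above."""
    try:
        return TRANSITIONS[(state, action)]
    except KeyError:
        raise ValueError(f"cannot {action} a query that is {state}") from None


def ready_for_lock(query_states, monitoring_complete):
    """Lock requires every query closed and monitoring complete."""
    return monitoring_complete and all(s == "closed" for s in query_states)


state = advance(advance("open", "respond"), "close")
print(state)  # closed
print(ready_for_lock([state, "answered"], monitoring_complete=True))  # False
```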

**Source Documentation:**

**Definition of Source Documents:**
- Original records of clinical findings, observations, or activities
- Examples: Medical records, progress notes, lab reports, imaging reports, ECG printouts, device interrogation reports, study-specific worksheets

**Source Data Verification (SDV):**
- Monitor compares eCRF data to source documents
- Verify accuracy, completeness, and consistency
- 100% SDV for key data points; targeted SDV for others
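
A minimal sketch of that split: every key field is verified, and a share of the remaining fields is selected. Seeded random sampling stands in here for "targeted" selection, which in practice would likely be risk-driven; the field names and percentage are hypothetical.

```python
import math
import random


def select_sdv_fields(fields, key_fields, percent_other, seed):
    """Return fields to verify: all key fields plus a sample of the rest."""
    key = [f for f in fields if f in key_fields]
    others = [f for f in fields if f not in key_fields]
    # Round up so any nonzero percentage selects at least one field.
    sample_size = math.ceil(len(others) * percent_other / 100)
    # A recorded seed makes the selection reproducible for audit.
    sampled = random.Random(seed).sample(others, sample_size)
    return key + sorted(sampled)


# Hypothetical eCRF fields.
fields = ["consent_date", "primary_endpoint", "height", "weight", "pulse", "temp"]
selected = select_sdv_fields(fields, {"consent_date", "primary_endpoint"}, 25, seed=1)
print(len(selected))  # 3 (two key fields plus one sampled field)
```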

**Source Document Requirements:**
- Contemporaneous: Recorded at the time of the event
- Original: First recording of information
- Accurate and complete
- Legible
- Attributable: Signed and dated by person performing/recording procedure
- Traceable to participant: Subject ID included

**Data Security:**

**Electronic Systems:**
- Secure servers: Data stored on secure, password-protected servers
- Encryption: Data encrypted during storage and transmission
- Access controls: Role-based access; unique user IDs
- Audit trails: 21 CFR Part 11 compliant; system logs all data entries, modifications, deletions with user ID and timestamp
- Backups: Regular automated backups; disaster recovery plan
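
The audit trail requirement amounts to an append-only log that keeps the previous value alongside the user ID and timestamp. This in-memory sketch illustrates that shape only and does not by itself establish 21 CFR Part 11 compliance; the class names and the mandatory reason for change are assumptions.

```python
from dataclasses import dataclass
from datetime import datetime, timezone


@dataclass(frozen=True)
class AuditEntry:
    """One immutable log row (hypothetical structure)."""
    action: str
    field: str
    old: object
    new: object
    user_id: str
    timestamp: datetime
    reason: str


class AuditedRecord:
    """Hypothetical eCRF record that logs every entry, modification, and deletion."""

    def __init__(self):
        self._values = {}
        self._trail = []

    def _log(self, action, field, old, new, user_id, reason):
        now = datetime.now(timezone.utc)
        self._trail.append(AuditEntry(action, field, old, new, user_id, now, reason))

    def set(self, field, value, user_id, reason=""):
        exists = field in self._values
        if exists and not reason:
            # Assumption: changes to existing data require a stated reason.
            raise ValueError("reason for change is required")
        action = "modify" if exists else "enter"
        self._log(action, field, self._values.get(field), value, user_id, reason)
        self._values[field] = value

    def delete(self, field, user_id, reason):
        # The value leaves the record but survives in the trail.
        self._log("delete", field, self._values.pop(field), None, user_id, reason)

    @property
    def trail(self):
        return tuple(self._trail)  # A copy, so callers cannot alter the log.


rec = AuditedRecord()
rec.set("weight_kg", 27, "crc01")
rec.set("weight_kg", 72, "crc01", reason="transcription error")
print([(e.action, e.old, e.new) for e in rec.trail])
# [('enter', None, 27), ('modify', 27, 72)]
```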

**Physical Records:**
- Locked storage: Source documents and regulatory documents stored in locked cabinets
- Restricted access: Only authorized site personnel have access

**Study Records Retention:**

**Duration:**
- Per ICH-GCP: Minimum 2 years after last approval of marketing application or longer per local regulations
- Per FDA (devices, 21 CFR 812.140): 2 years after investigation terminated or concluded
- Per FDA (drugs, 21 CFR 312.62): 2 years after marketing application approved or 2 years after IND closed
- Sponsor specifies exact retention period (typically 15-25 years)
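
When several retention rules apply, the longest one governs. A minimal sketch, assuming each rule reduces to a trigger date plus a number of years; the function names and dates are hypothetical.

```python
from datetime import date


def add_years(start, years):
    """Shift a date by whole years, moving Feb 29 to Mar 1 in non-leap years."""
    try:
        return start.replace(year=start.year + years)
    except ValueError:
        return date(start.year + years, 3, 1)


def retain_until(rules):
    """Return the latest retention end date across (trigger_date, years) rules.

    Returns None if any trigger has not occurred yet, meaning: keep retaining.
    """
    if any(trigger is None for trigger, _ in rules):
        return None
    return max(add_years(trigger, years) for trigger, years in rules)


rules = [
    (date(2030, 6, 15), 2),   # Hypothetical approval date, 2-year regulatory minimum.
    (date(2027, 9, 30), 15),  # Hypothetical study closure, 15-year sponsor period.
]
print(retain_until(rules))  # 2042-09-30
```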

**What to Retain:**
- Regulatory documents: Protocol, amendments, ICF versions, IRB approvals, FDA correspondence
- Source documents: Medical records, lab reports, imaging
- CRFs: Electronic or paper CRFs
- Monitoring reports
- Safety reports
- Final study report

**Archiving:**
- After study closure, records archived per sponsor procedures
- Sites notified when records may be destroyed

#### 10.10 Protocol Deviations (30 lines):

**Definition:**
- Protocol deviation: Any departure from protocol procedures, inclusion/exclusion criteria, or good clinical practice

**Classification:**

**Major Deviation:**
- Affects participant safety, rights, or welfare
- Affects data integrity or study results
- Examples: Enrollment of ineligible participant, administration of wrong dose, failure to obtain informed consent, failure to report SAE

**Minor Deviation:**
- Does not affect safety, rights, or data integrity
- Examples: Visit conducted outside window (if clinically acceptable), minor documentation error

**Reporting:**
- To sponsor: All deviations reported to sponsor
  - Major deviations: Immediately (within 24 hours)
  - Minor deviations: Routine reporting (with data transmission)
- To IRB: Major deviations reported to IRB per IRB requirements (typically within 5-10 days)
- Documentation: Deviation log maintained at site
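
The classification and reporting rules can be sketched as one decision. This assumes the clock starts when the site discovers the deviation and that the IRB window is in calendar days, defaulting to the short end of the 5-10 day range; the names are hypothetical and the IRB's own policy takes precedence.

```python
from datetime import datetime, timedelta


def reporting_plan(discovered, affects_participant, affects_data, irb_days=5):
    """Classify a deviation and return its reporting deadlines (hypothetical helper)."""
    if affects_participant or affects_data:
        return {
            "classification": "major",
            "sponsor_due": discovered + timedelta(hours=24),
            "irb_due": discovered + timedelta(days=irb_days),  # Assumed calendar days.
        }
    # Minor deviations go to the sponsor with routine data transmission: no fixed deadline.
    return {"classification": "minor", "sponsor_due": None, "irb_due": None}


plan = reporting_plan(datetime(2025, 12, 3, 9, 0), affects_participant=True, affects_data=False)
print(plan["classification"], plan["sponsor_due"])  # major 2025-12-04 09:00:00
```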

**Management:**
- Root cause analysis: Investigate cause of deviation
- Corrective action: Implement corrective action to prevent recurrence
- Preventive action: Identify and address potential deviations before they occur
- Monitor trends: Track deviation rates; identify systemic issues

**Impact on Analysis:**
- Per-protocol population: Major deviations may exclude participant from PP population (see Section 10.3)

#### 10.11 Publication and Data Sharing Policy (40 lines):

**Authorship:**
- Per International Committee of Medical Journal Editors (ICMJE) criteria, all four of which must be met:
  1. Substantial contributions to conception or design, or to data acquisition, analysis, or interpretation
  2. Drafting the manuscript or revising it critically for important intellectual content
  3. Final approval of the version to be published
  4. Agreement to be accountable for all aspects of the work
- Investigators and key contributors are eligible for authorship
- Sponsor representatives may be co-authors if they meet ICMJE criteria

**Publication Timeline:**
- Primary manuscript: Target within 12 months of study completion
- Presentations: Results presented at scientific meetings (oral or poster)
- Secondary manuscripts: Exploratory analyses, subgroup analyses

**Review and Approval:**
- Sponsor review: Sponsor reviews manuscript to ensure accuracy and protect confidential information
- Review period: [X] days (e.g., 30-60 days)
- Sponsor may request delays for patent filing or confidentiality

**Authorship Disputes:**
- Resolved by steering committee or PI

**Data Sharing:**
- Individual Participant Data (IPD): Deidentified IPD may be available upon reasonable request after publication
- Who can access: Qualified researchers
- What data: Deidentified data at participant level
- When: After publication of primary manuscript (typically 6-12 months after publication)
- How: Data use agreement required; request submitted to sponsor
- Why: For meta-analyses, secondary analyses (must specify research question)
- Embargo period: [X] months after publication before data shared

**ClinicalTrials.gov:**
- Results posted per 42 CFR Part 11 (if applicable): Within 1 year of primary completion date
- Includes: Participant flow, baseline characteristics, primary and secondary outcome measures, adverse events

#### 10.12 Conflict of Interest Policy (30 lines):

**Financial Disclosure:**
- Per 21 CFR Part 54 (Financial Disclosure by Clinical Investigators)
- All investigators and sub-investigators disclose financial interests

**Disclosable Financial Interests:**
1. Compensation to investigator where any payment is tied to study outcome
2. Proprietary interest in the product (patent, trademark, copyright, licensing)
3. Equity interest in sponsor (exceeding $50,000)
4. Significant payments of other sorts (exceeding $25,000 annually for services not directly related to study)
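
The four categories can be sketched as a screening function. The caller supplies other payments already totaled for the year; the parameter names are hypothetical.

```python
def disclosable_interests(outcome_tied_pay=False, proprietary_interest=False,
                          equity_usd=0, other_payments_usd=0):
    """Return the disclosure categories triggered (hypothetical helper)."""
    found = []
    if outcome_tied_pay:
        found.append("outcome-dependent compensation")
    if proprietary_interest:
        found.append("proprietary interest")
    if equity_usd > 50_000:
        found.append("equity interest")
    # "Exceeding" is strict: exactly $25,000 does not trigger this category.
    if other_payments_usd > 25_000:
        found.append("significant payments of other sorts")
    return found


print(disclosable_interests(equity_usd=60_000))
# ['equity interest']
```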

**Disclosure Process:**
- Investigators complete financial disclosure form annually and at study completion
- Submit to sponsor
- Sponsor maintains disclosure records
- Sponsor submits to FDA with marketing application

**Conflict Management:**
- Sponsor reviews disclosures
- If potential COI identified: Assess whether COI could affect data integrity
- Mitigation strategies:
  - Increased monitoring
  - Independent data verification
  - Exclude investigator from study
  - Disclose COI to IRB and in publications
- IRB may review and approve or require additional mitigation

#### 10.13 Additional Considerations (20-40 lines):

**Study-Specific Operational Details:**
- [Include any study-specific operational considerations not covered elsewhere]
- [Example: Special equipment requirements, special laboratory procedures, biospecimen handling, imaging core lab procedures, centralized assessments]

**Emergency Procedures (if applicable):**
- Emergency contact information for study team (24/7)
- Emergency unblinding procedures (reference Section 7.4)
- Management of medical emergencies related to intervention (reference Section 7.2 or 9.3)

**Special Equipment or Facility Requirements:**
- [Specify if study requires special equipment, facilities, certifications]
- [Example: "Sites must have capability for 24-hour monitoring for first infusion"]

#### 10.14 Abbreviations (30 lines):

**Generate comprehensive abbreviation list in alphabetical order.**

Include all abbreviations used in protocol.

**Format:** Abbreviation | Full Term

**Example abbreviations (generate complete list specific to protocol):**
- AE: Adverse Event
- ALT: Alanine Aminotransferase
- ANC: Absolute Neutrophil Count
- ANCOVA: Analysis of Covariance
- AST: Aspartate Aminotransferase
- BP: Blood Pressure
- CFR: Code of Federal Regulations
- CI: Confidence Interval
- CrCl: Creatinine Clearance
- CRF: Case Report Form
- CT: Computed Tomography
- CTCAE: Common Terminology Criteria for Adverse Events
- DSMB: Data Safety Monitoring Board
- ECG: Electrocardiogram
- eCRF: Electronic Case Report Form
- EDC: Electronic Data Capture
- FDA: Food and Drug Administration
- GCP: Good Clinical Practice
- HIPAA: Health Insurance Portability and Accountability Act
- HR: Hazard Ratio
- ICF: Informed Consent Form
- ICH: International Council for Harmonisation
- IDE: Investigational Device Exemption
- IFU: Instructions for Use
- IND: Investigational New Drug
- IRB: Institutional Review Board
- ITT: Intent-to-Treat
- IV: Intravenous
- LVEF: Left Ventricular Ejection Fraction
- MedDRA: Medical Dictionary for Regulatory Activities
- MMRM: Mixed Model for Repeated Measures
- MRI: Magnetic Resonance Imaging
- OR: Odds Ratio
- PD: Pharmacodynamics
- PI: Principal Investigator
- PK: Pharmacokinetics
- PMA: Premarket Approval
- PP: Per-Protocol
- PRO: Patient-Reported Outcome
- QTc: Corrected QT Interval
- RCT: Randomized Controlled Trial
- SAE: Serious Adverse Event
- SD: Standard Deviation
- SoA: Schedule of Activities
- SOC: System Organ Class
- SOP: Standard Operating Procedure
- SUSAR: Suspected Unexpected Serious Adverse Reaction
- ULN: Upper Limit of Normal
- WOCBP: Women of Childbearing Potential

[Generate complete list specific to this protocol]
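
Both requirements (complete coverage and alphabetical order) lend themselves to a mechanical check. This sketch assumes any word with two or more capital letters is an abbreviation, a heuristic that will also catch all-caps emphasis; the function names are hypothetical.

```python
import re

# Assumption: two or more capitals marks an abbreviation (SAE, eCRF, SoA, QTc).
ABBREVIATION = re.compile(r"\b[A-Za-z]*[A-Z][A-Za-z]*[A-Z][A-Za-z]*\b")


def undefined_abbreviations(text, glossary):
    """Return abbreviations used in `text` but missing from `glossary`."""
    found = set(ABBREVIATION.findall(text))
    # Treat a plural such as "SAEs" as defined when "SAE" is in the glossary.
    missing = {a for a in found
               if a not in glossary and a.removesuffix("s") not in glossary}
    return sorted(missing, key=str.casefold)


def alphabetized(glossary):
    """Sort case-insensitively so eCRF and SoA land among the capitalized entries."""
    return sorted(glossary, key=str.casefold)


glossary = {"SOC", "SoA", "SAE", "eCRF"}
text = "All SAEs are entered in the eCRF and checked during SDV."
print(undefined_abbreviations(text, glossary))  # ['SDV']
print(alphabetized(glossary))  # ['eCRF', 'SAE', 'SoA', 'SOC']
```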

---

### Section 11: REFERENCES (60-150 lines)

**Generate 30-60 references organized by category using Step 1 research data.**

#### A. FDA Guidance Documents (5-10 from Step 1):
FDA. [Title]. [Date]. Available at: [URL]
[List guidance documents from Step 1 relevant to the indication/intervention]

#### B. Similar Clinical Trials (10-20 from Step 1):
[Authors]. [Title]. [Journal]. [Year];[Vol]:[Pages]. ClinicalTrials.gov Identifier: NCT[number].
[List the similar trials from Step 1 that informed the protocol design]

#### C. Device-Specific References (IF device - 5-10):
- FDA. [Predicate Device] 510(k) Summary. K[number]. [Date]. Available at: https://www.accessdata.fda.gov/...
- FDA. De Novo Classification Order for [Device]. DEN[number]. [Date]. Available at: https://www.accessdata.fda.gov/...
- FDA. [Device] Classification. Product Code: [ABC]. Available at: https://www.accessdata.fda.gov/scripts/cdrh/cfdocs/cfPCD/classification.cfm
- FDA. Class II Special Controls Guidance: [Device Type]. [Date]. Available at: https://www.fda.gov/...

#### D. Background Literature (10-20):
[Standard citation format - AMA or Vancouver style]
[Key publications on disease, intervention mechanism, prior studies]

#### E. Intervention Documentation (2-5):
- [Manufacturer]. [Drug/Device Name] Investigator's Brochure/IFU. Version [X]. [Date]. [Mark TBD if needed]
- [Manufacturer]. [Device Name] Technical Specifications. [Date]. [Mark TBD if applicable]

#### F. Regulatory References (5-10):
1. FDA. 21 CFR Part 50: Protection of Human Subjects. Available at: https://www.accessdata.fda.gov/scripts/cdrh/cfdocs/cfcfr/CFRSearch.cfm?CFRPart=50
2. FDA. 21 CFR Part 56: Institutional Review Boards. Available at: https://www.accessdata.fda.gov/scripts/cdrh/cfdocs/cfcfr/CFRSearch.cfm?CFRPart=56
3. FDA. 21 CFR Part 312 (Drugs) OR 21 CFR Part 812 (Devices). Available at: https://www.accessdata.fda.gov/scripts/cdrh/cfdocs/cfcfr/...
4. ICH E6(R2): Guideline for Good Clinical Practice. Nov 2016. Available at: https://database.ich.org/sites/default/files/E6_R2_Addendum.pdf
5. WMA Declaration of Helsinki: Ethical Principles for Medical Research. 2013. Available at: https://www.wma.net/policies-post/...
[Additional FDA/EMA guidance relevant to intervention/indication]

---

### Step 5: Create Operations File

Create `waypoints/04_protocol_operations.md` with Sections 8-11 only.

**Procedure:**
1. Generate Section 8 content
2. Generate Section 9 content (using sample size calculation results)
3. Generate Section 10 content
4. Generate Section 11 content
5. Write all sections to new file `waypoints/04_protocol_operations.md`
6. Confirm file creation successful

**Note:** The final concatenation of all sections is performed by the next subskill (workflow Step 5), not by this execution step.
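
The write-and-confirm part of this procedure might look like the sketch below. It assumes the generated sections are held as strings keyed by section number and that subsection headings start with their number (for example `#### 8.3.1`); the function names are hypothetical, and the expected subsection ranges come from the Quality Checks list.

```python
import re
from pathlib import Path

SECTIONS = (8, 9, 10, 11)
EXPECTED = [f"8.3.{i}" for i in range(1, 10)] + [f"9.4.{i}" for i in range(1, 11)]


def write_operations_file(sections, path):
    """Write Sections 8-11 in order and return the file size in bytes."""
    empty = [n for n in SECTIONS if not sections.get(n, "").strip()]
    if empty:
        raise ValueError(f"sections not generated: {empty}")
    path = Path(path)
    path.parent.mkdir(parents=True, exist_ok=True)
    body = "\n\n".join(sections[n].strip() for n in SECTIONS) + "\n"
    path.write_text(body, encoding="utf-8")
    return path.stat().st_size


def missing_subsections(text):
    """Return expected AE/SAE and statistical subsections that have no heading."""
    # Capturing the whole number keeps 9.4.10 from being counted as 9.4.1.
    numbers = set(re.findall(r"^#+\s+(\d+(?:\.\d+)+)\b", text, flags=re.MULTILINE))
    return [n for n in EXPECTED if n not in numbers]
```

Call `write_operations_file(sections, "waypoints/04_protocol_operations.md")`, then pass the file's text to `missing_subsections`; an empty list means every expected heading was found.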

### Step 6: Update Protocol Metadata

Update `waypoints/02_protocol_metadata.json`:
- Set `step_4_status` to "completed"
- Add sections 9, 10, 11, 12 to `sections_completed` array
- Update `protocol_status` to "sections_complete" (final concatenation pending)
- Add `waypoint_files` object tracking all protocol section files
- Update notes

**Example:**
```json
{
  "intervention_id": "[from metadata]",
  "intervention_name": "[from metadata]",
  "protocol_version": "1.0 Draft",
  "protocol_date": "[current date]",
  "study_design": "[from Phase 1]",
  "enrollment_target": "[from sample size calculation: adjusted_n_total]",
  "primary_endpoint": "[from Section 4]",
  "duration_months": "[from Phase 1 or generated]",
  "regulatory_pathway": "[IDE or IND]",
  "protocol_status": "sections_complete",
  "waypoint_files": {
    "foundation": "02_protocol_foundation.md",
    "intervention": "03_protocol_intervention.md",
    "operations": "04_protocol_operations.md"
  },
  "step_2_status": "completed",
  "step_3_status": "completed",
  "step_4_status": "completed",
  "sections_completed": [1, 2, 3, 4, 5, 6, 7, 8, 9, 10, 11, 12],
  "sections_pending": [],
  "sample_size_calculated": true,
  "sample_size_n_per_arm": "[from calculation]",
  "sample_size_n_total": "[from calculation]",
  "notes": [
    "DRAFT for planning purposes",
    "All sections (1-12) generated",
    "Final concatenation pending in Step 5",
    "Sample size calculation completed",
    "Requires biostatistician review",
    "Requires clinical expert review",
    "Requires IRB approval",
    "Requires FDA feedback"
  ]
}
```
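
A minimal sketch of the status, section, and file-tracking part of this update, written as read-modify-write so fields from earlier steps are preserved. The function name is hypothetical, and it assumes the section arrays hold integers; sample size fields and notes would be set the same way.

```python
import json
from pathlib import Path

NEW_SECTIONS = {9, 10, 11, 12}  # Sections Step 6 adds to sections_completed.


def update_protocol_metadata(path):
    """Mark Step 4 complete without discarding existing fields (hypothetical helper)."""
    path = Path(path)
    meta = json.loads(path.read_text(encoding="utf-8"))

    meta["step_4_status"] = "completed"
    meta["protocol_status"] = "sections_complete"
    # A set union keeps the update safe to rerun: no duplicate section numbers.
    completed = set(meta.get("sections_completed", [])) | NEW_SECTIONS
    meta["sections_completed"] = sorted(completed)
    meta["sections_pending"] = [
        n for n in meta.get("sections_pending", []) if n not in completed
    ]
    meta["waypoint_files"] = {
        "foundation": "02_protocol_foundation.md",
        "intervention": "03_protocol_intervention.md",
        "operations": "04_protocol_operations.md",
    }

    path.write_text(json.dumps(meta, indent=2) + "\n", encoding="utf-8")
    return meta
```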

### Step 7: Update Intervention Metadata

Update `waypoints/intervention_metadata.json`:
- Add "04-protocol-operations" to `completed_steps` array
- Set `protocol_status` to "sections_complete"
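
These two changes might be applied as follows. The function name is hypothetical, and skipping the append when the entry already exists is an assumption meant to keep reruns from duplicating it.

```python
import json
from pathlib import Path


def update_intervention_metadata(path, step="04-protocol-operations"):
    """Record this step in the intervention metadata (hypothetical helper)."""
    path = Path(path)
    meta = json.loads(path.read_text(encoding="utf-8"))
    steps = meta.setdefault("completed_steps", [])
    if step not in steps:  # Append once, preserving the existing order.
        steps.append(step)
    meta["protocol_status"] = "sections_complete"
    path.write_text(json.dumps(meta, indent=2) + "\n", encoding="utf-8")
    return meta
```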

### Step 8: Display Summary

Display concise summary with:
- Intervention name, protocol version, date
- Step 4 completion status
- ALL Sections generated: 1-12
- Operations file created with size
- Sample size calculation results
- DRAFT disclaimer
- Next steps: Proceed to Step 5 for final protocol concatenation

**Example output:**
```
✅ Step 4: Operations and Statistics - COMPLETED
✅ ALL PROTOCOL SECTIONS GENERATED

Intervention: [Name]
Protocol: Version 1.0 Draft (2025-12-03)

📊 Sample Size Calculation:
  • Primary Endpoint: [Endpoint name]
  • Sample Size Per Arm: [n_per_arm]
  • Total Enrollment Target: [adjusted_n_total]
  • Power: [power]%, Alpha: [alpha]

Protocol Status: All 12 Sections Generated
  ✓ Section 1: Statement of Compliance
  ✓ Section 2: Protocol Summary
  ✓ Section 3: Introduction
  ✓ Section 4: Objectives and Endpoints
  ✓ Section 5: Study Design
  ✓ Section 6: Study Population
  ✓ Section 7: Study Intervention
  ✓ Section 8: Discontinuation
  ✓ Section 9: Study Assessments (with AE/SAE reporting)
  ✓ Section 10: Statistical Considerations (with sample size)
  ✓ Section 10: Supporting Documentation and Operations
  ✓ Section 11: References

Files Created/Updated:
  • waypoints/04_protocol_operations.md (NEW: Sections 8-11, ~[lines] lines)
  • waypoints/02_protocol_foundation.md (Sections 1-5)
  • waypoints/03_protocol_intervention.md (Sections 6-7)
  • waypoints/02_protocol_metadata.json (UPDATED)
  • waypoints/02_sample_size_calculation.json (CREATED)
  • waypoints/intervention_metadata.json (UPDATED)

⚠️  DRAFT STATUS: This protocol is preliminary and requires:
  • Biostatistician review and validation of sample size
  • Clinical expert review of all content
  • IRB approval before implementation
  • FDA Pre-Submission or IND/IDE feedback
  • Legal/compliance review

Next Steps:
  1. Proceed to Step 5 to concatenate all sections into final protocol
  2. Review complete protocol after Step 5
  3. Validate sample size calculation with biostatistician
  4. Submit to FDA for Pre-Submission meeting (if applicable)
  5. Submit to IRB for approval
```

## Output Files

**Created:**
- `waypoints/04_protocol_operations.md` (Sections 8-11)
- `waypoints/02_sample_size_calculation.json` (sample size calculation results)

**Updated:**
- `waypoints/02_protocol_metadata.json` (step 4 marked complete, waypoint_files added)
- `waypoints/intervention_metadata.json` (step 4 marked complete)

**Existing (from prior phases):**
- `waypoints/02_protocol_foundation.md` (Sections 1-6 from Step 2)
- `waypoints/03_protocol_intervention.md` (Sections 7-8 from Step 3)

**To be created in Step 5:**
- `waypoints/protocol_complete.md` (Final concatenated protocol with all 12 sections)

## Error Handling

**If Step 3 not completed:**
```
Error: Step 3 must be completed first.
Current status: step_3_status = [status]

Please complete Step 3 to generate intervention details (Sections 7-8) before proceeding to Phase 4.
```

**If protocol section files missing:**
```
Error: Required protocol section files not found.
Expected:
  - waypoints/02_protocol_foundation.md (Phase 2 output)
  - waypoints/03_protocol_intervention.md (Phase 3 output)

Please ensure Phases 2 and 3 are completed before proceeding to Phase 4.
```
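
The two blocking conditions above can be detected in one pass. In this sketch the function name and shortened messages are hypothetical, and a missing metadata file is assumed to mean Step 3 is not complete.

```python
import json
from pathlib import Path

REQUIRED_FILES = ("02_protocol_foundation.md", "03_protocol_intervention.md")


def prerequisite_errors(waypoints="waypoints"):
    """Return every blocking problem; an empty list means it is safe to proceed."""
    waypoints = Path(waypoints)
    errors = []

    meta_path = waypoints / "02_protocol_metadata.json"
    status = None  # Assumption: no metadata file counts as "not completed".
    if meta_path.is_file():
        status = json.loads(meta_path.read_text(encoding="utf-8")).get("step_3_status")
    if status != "completed":
        errors.append(f"Step 3 must be completed first (step_3_status = {status})")

    for name in REQUIRED_FILES:
        if not (waypoints / name).is_file():
            errors.append(f"Required protocol section file not found: {name}")
    return errors
```

Collecting all errors, rather than stopping at the first, lets the user fix everything in one round.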

**If sample size calculation fails:**
```
Warning: Sample size calculation could not be performed.
Error: [error message]

Falling back to pattern-based approach using similar trials from Phase 1.
⚠️  IMPORTANT: Sample size requires biostatistician review and validation.

Proceeding with protocol generation using enrollment target from similar trials.
```
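
The fallback path could be structured as below. The "pattern-based approach" uses the enrollment numbers of similar trials from Step 1 research, so the caller passes in the enrollment target taken from those trials; `calculate` is a hypothetical stand-in for whatever invokes `scripts/sample_size_calculator.py`.

```python
def enrollment_target(calculate, similar_trials_target):
    """Try the formal calculation, else fall back to similar trials (hypothetical helper)."""
    try:
        return {"n_total": calculate(), "sample_size_calculated": True, "warning": None}
    except Exception as exc:  # Any calculator failure triggers the fallback.
        return {
            "n_total": similar_trials_target,
            "sample_size_calculated": False,
            "warning": f"{exc}; requires biostatistician review and validation",
        }


def failing_calculation():
    raise ValueError("effect size not provided")  # Simulated failure.


result = enrollment_target(failing_calculation, 160)
print(result["n_total"], result["sample_size_calculated"])  # 160 False
```

Returning `sample_size_calculated` as false keeps the protocol metadata accurate about where the number came from.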

## Quality Checks

Before finalizing, verify:
- [ ] Sample size calculation completed successfully (or fallback with disclaimer)
- [ ] Section 8 generated with ALL 9 AE/SAE subsections (8.3.1-8.3.9)
- [ ] Section 9 generated with ALL 10 statistical subsections (9.4.1-9.4.10)
- [ ] Sample size section uses actual values from calculation JSON file
- [ ] Section 10 includes all operational subsections
- [ ] Section 11 includes 30-60 references organized by category
- [ ] Content appended successfully to existing protocol draft
- [ ] Protocol metadata updated correctly
- [ ] Intervention metadata updated correctly
- [ ] COMPLETE protocol now contains all 11 sections

## Notes

- **Sample size calculation is interactive** - requires user input
- Output stays within token limits by focusing on Sections 8-11 only
- **This step generates the final sections** - all 11 sections are now generated but not yet concatenated
- User must proceed to Step 5 for final protocol concatenation
